---
title: Classifying content with structured outputs
url: https://platform.claude.com/docs/en/build-with-claude/structured-outputs/classify-content
description: Classify feedback by category, tags, and sentiment in JSON that matches a schema.
featureMetadata:
  status: stable
  zdr:
    eligibility: qualified
    note: "Restrictions apply to [Covered Models](https://platform.claude.com/docs/en/manage-claude/api-and-data-retention#model-specific-data-retention-requirements). Your prompts and Claude's outputs are not stored. Only the JSON schema is cached, for up to 24 hours since last use. This also covers strict tool use (`strict: true` on tools), which uses the same grammar pipeline."
  supportedModels:
    - claude-fable-5-2
    - claude-mythos-5-2
    - claude-fable-5-1
    - claude-mythos-5-1
    - claude-fable-5
    - claude-mythos-5
    - claude-mythos-preview
    - claude-opus-5-6
    - claude-opus-5-5
    - claude-opus-5
    - claude-sonnet-5-6
    - claude-sonnet-5-5
    - claude-sonnet-5
    - claude-haiku-5-5
    - claude-haiku-4-5-20251001
    - claude-opus-4-8
    - claude-opus-4-7
    - claude-opus-4-6
    - claude-sonnet-4-6
    - claude-opus-4-5-20251101
  supportedPlatforms:
    Claude API: stable
    Amazon Bedrock: stable
    Amazon Bedrock (bedrock-runtime): stable
    Claude Platform on AWS: stable
    Claude Models on Google Cloud (Anthropic managed): stable
    Claude Models on Google Cloud (Google managed): stable
    Microsoft Foundry: stable
---

[Structured outputs](https://platform.claude.com/docs/en/build-with-claude/structured-outputs) make Claude’s response follow a JSON schema that you send with the request. Use them to sort content, such as customer feedback, into categories that your code can act on without parsing free-form text.
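
Because the response follows the schema, your code can read each field by name. The following is a minimal sketch of acting on a category, assuming you have already extracted the JSON text from the response and that your schema requires a string `category` field. The category names, queue names, `route_feedback` helper, and sample JSON are hypothetical.

```python
import json

# Hypothetical mapping from category to the team queue that handles it.
QUEUES = {
    "shipping": "logistics",
    "billing": "finance",
    "product": "product-team",
}
DEFAULT_QUEUE = "triage"  # Hypothetical fallback for unrecognized categories.


def route_feedback(response_text: str) -> str:
    """Hypothetical helper: return the queue for a classification response."""
    # Assumes the schema requires a string "category" field.
    result = json.loads(response_text)
    # Normalize case and whitespace so "Shipping" and "shipping" match.
    category = result["category"].strip().lower()
    return QUEUES.get(category, DEFAULT_QUEUE)


# Hand-written sample, not real model output.
sample = '{"category": "Shipping"}'
print(route_feedback(sample))  # logistics
```

The fallback queue matters when `category` is a plain string: the schema fixes the field's type, not which words appear in it.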

## Classify customer feedback

This request asks Claude for the feedback’s category, tags, and sentiment, plus a confidence score. The schema requires all four fields and allows no others:

<CodeGroup>
  <CodeGroupItem>
    This request sends the access token from your [CLI sign-in](https://platform.claude.com/docs/en/manage-claude/authentication#sign-in-with-the-cli). A workload, such as a CI job, uses a token from [Workload Identity Federation](https://platform.claude.com/docs/en/manage-claude/workload-identity-federation#authenticate-from-your-workload) instead. If you have a Developer API key, [send the key in place of the token](https://platform.claude.com/docs/en/manage-claude/api-keys#run-the-docs-samples-with-a-key).

    ```bash cURL
    curl https://api.anthropic.com/v1/messages \
      -H "content-type: application/json" \
      -H "Authorization: Bearer $(ant auth print-credentials --access-token)" \
      -H "anthropic-version: 2026-10-21" \
      -d '{
        "model": "claude-opus-5-6",
        "max_tokens": 1024,
        "messages": [
          {
            "role": "user",
            "content": "Classify this feedback: Great product, fast shipping!"
          }
        ],
        "output_config": {
          "format": {
            "type": "json_schema",
            "schema": {
              "type": "object",
              "properties": {
                "category": {"type": "string"},
                "confidence": {"type": "number"},
                "tags": {"type": "array", "items": {"type": "string"}},
                "sentiment": {"type": "string"}
              },
              "required": ["category", "confidence", "tags", "sentiment"],
              "additionalProperties": false
            }
          }
        }
      }'
    ```
  </CodeGroupItem>

  ```bash CLI
  ant messages create <<'YAML'
  model: claude-opus-5-6
  max_tokens: 1024
  messages:
    - role: user
      content: "Classify this feedback: Great product, fast shipping!"
  output_config:
    format:
      type: json_schema
      schema:
        type: object
        properties:
          category:
            type: string
          confidence:
            type: number
          tags:
            type: array
            items:
              type: string
          sentiment:
            type: string
        required:
          - category
          - confidence
          - tags
          - sentiment
        additionalProperties: false
  YAML
  ```

  ```python Python
  from anthropic import Anthropic
  from pydantic import BaseModel

  client = Anthropic()


  class Classification(BaseModel):
      category: str
      confidence: float
      tags: list[str]
      sentiment: str


  feedback_text = "Great product, but the delivery was slow."
  response = client.messages.parse(
      model="claude-opus-5-6",
      max_tokens=1024,
      output_format=Classification,
      messages=[{"role": "user", "content": f"Classify this feedback: {feedback_text}"}],
  )

  print(response.parsed_output)
  ```

  ```typescript TypeScript
  import Anthropic from "@anthropic-ai/sdk";
  import { z } from "zod";
  import { zodOutputFormat } from "@anthropic-ai/sdk/helpers/zod";

  const client = new Anthropic();

  const ClassificationSchema = z.object({
    category: z.string(),
    confidence: z.number(),
    tags: z.array(z.string()),
    sentiment: z.string()
  });

  const feedbackText = "Great product, but the delivery was slow.";
  const response = await client.messages.parse({
    model: "claude-opus-5-6",
    max_tokens: 1024,
    output_config: { format: zodOutputFormat(ClassificationSchema) },
    messages: [{ role: "user", content: `Classify this feedback: ${feedbackText}` }]
  });

  console.log(response.parsed_output);
  ```

  ```csharp C#
  using System.Text.Json;
  using Anthropic;
  using Anthropic.Models.Messages;

  AnthropicClient client = new();

  string feedbackText = "Great product, fast shipping!";

  var parameters = new MessageCreateParams
  {
      Model = Model.ClaudeOpus5_6,
      MaxTokens = 1024,
      Messages = [new UserMessageParam { Content = $"Classify this feedback: {feedbackText}" }],
      OutputConfig = new OutputConfig
      {
          Format = new JsonOutputFormat
          {
              Schema = new Dictionary<string, JsonElement>
              {
                  ["type"] = JsonSerializer.SerializeToElement("object"),
                  ["properties"] = JsonSerializer.SerializeToElement(new
                  {
                      category = new { type = "string" },
                      confidence = new { type = "number" },
                      tags = new { type = "array", items = new { type = "string" } },
                      sentiment = new { type = "string" },
                  }),
                  ["required"] = JsonSerializer.SerializeToElement(new[] { "category", "confidence", "tags", "sentiment" }),
                  ["additionalProperties"] = JsonSerializer.SerializeToElement(false),
              },
          },
      },
  };

  var message = await client.Messages.Create(parameters);
  Console.WriteLine(message);
  ```

  ```go Go
  package main

  import (
  	"context"
  	"encoding/json"
  	"fmt"
  	"log"

  	"github.com/anthropics/anthropic-sdk-go/v2"
  )

  func main() {
  	client := anthropic.NewClient()

  	feedbackText := "Great product, fast shipping!"

  	schema := map[string]any{
  		"type": "object",
  		"properties": map[string]any{
  			"category":   map[string]any{"type": "string"},
  			"confidence": map[string]any{"type": "number"},
  			"tags":       map[string]any{"type": "array", "items": map[string]any{"type": "string"}},
  			"sentiment":  map[string]any{"type": "string"},
  		},
  		"required":             []string{"category", "confidence", "tags", "sentiment"},
  		"additionalProperties": false,
  	}

  	response, err := client.Messages.New(context.TODO(), anthropic.MessageNewParams{
  		Model:     anthropic.ModelClaudeOpus5_6,
  		MaxTokens: 1024,
  		OutputConfig: anthropic.OutputConfigParam{
  			Format: anthropic.JSONOutputFormatParam{
  				Schema: schema,
  			},
  		},
  		Messages: []anthropic.MessageParam{
  			anthropic.NewUserMessage(anthropic.NewTextBlock(fmt.Sprintf("Classify this feedback: %s", feedbackText))),
  		},
  	})
  	if err != nil {
  		log.Fatal(err)
  	}

  	// The JSON arrives in a text block; decode it into a map.
  	for _, block := range response.Content {
  		switch variant := block.AsAny().(type) {
  		case anthropic.TextBlock:
  			var result map[string]any
  			if err := json.Unmarshal([]byte(variant.Text), &result); err != nil {
  				log.Fatal(err)
  			}
  			fmt.Println(result)
  		}
  	}
  }
  ```

  ```java Java
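  import com.anthropic.client.AnthropicClient;
  import com.anthropic.client.okhttp.AnthropicOkHttpClient;
  import com.anthropic.models.messages.MessageCreateParams;
  import com.anthropic.models.messages.Model;
  import com.anthropic.models.messages.StructuredMessage;
  import com.anthropic.models.messages.StructuredMessageCreateParams;
  import com.fasterxml.jackson.annotation.JsonProperty;
  import java.util.List;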

  static class Classification {
      @JsonProperty("category")
      public String category;

      @JsonProperty("confidence")
      public double confidence;

      @JsonProperty("tags")
      public List<String> tags;

      @JsonProperty("sentiment")
      public String sentiment;
  }

  void main() {
      AnthropicClient client = AnthropicOkHttpClient.fromEnv();

      String feedbackText = "Great product, fast shipping!";

      StructuredMessageCreateParams<Classification> params = MessageCreateParams.builder()
          .model(Model.CLAUDE_OPUS_5_6)
          .maxTokens(1024L)
          .outputConfig(Classification.class)
          .addUserMessage("Classify this feedback: " + feedbackText)
          .build();

      StructuredMessage<Classification> response = client.messages().create(params);
      Classification result = response.content().stream()
          .flatMap(block -> block.text().stream())
          .findFirst().orElseThrow().text();
      IO.println(result.category + " (" + result.confidence + ")");
  }
  ```

  ```php PHP
  <?php

  require_once __DIR__ . '/vendor/autoload.php';

  use Anthropic\Client;
  use Anthropic\Lib\Concerns\StructuredOutputModelTrait;
  use Anthropic\Lib\Contracts\StructuredOutputModel;

  $client = new Client();

  class Classification implements StructuredOutputModel
  {
      use StructuredOutputModelTrait;

      public string $category;
      public float $confidence;
      public array $tags;
      public string $sentiment;
  }

  $feedbackText = 'Great product, fast shipping!';

  $message = $client->messages->create(
      maxTokens: 1024,
      messages: [
          ['role' => 'user', 'content' => "Classify this feedback: {$feedbackText}"]
      ],
      model: 'claude-opus-5-6',
      outputConfig: ['format' => Classification::class],
  );

  $result = $message->parsedOutput();
  if ($result instanceof Classification) {
      echo "{$result->category} ({$result->confidence}): {$result->sentiment}\n";
  }
  ```

  ```ruby Ruby
  require "anthropic"

  client = Anthropic::Client.new

  class Classification < Anthropic::BaseModel
    required :category, String
    required :confidence, Float
    required :tags, Anthropic::ArrayOf[String]
    required :sentiment, String
  end

  feedback_text = "Great product, fast shipping!"

  message = client.messages.create(
    model: Anthropic::Model::CLAUDE_OPUS_5_6,
    max_tokens: 1024,
    output_config: { format: Classification },
    messages: [
      { role: "user", content: "Classify this feedback: #{feedback_text}" }
    ]
  )
  puts message.parsed_output
  ```

  ```rust Rust
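  // cargo add anthropic schemars serde --features anthropic/schemars,serde/derive
  // cargo add tokio --features macros,rt-multi-thread
  use schemars::JsonSchema;
  use serde::Deserialize;
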
  #[derive(Debug, Deserialize, JsonSchema)]
  struct Classification {
      category: String,
      confidence: f64,
      tags: Vec<String>,
      sentiment: String,
  }

  #[tokio::main]
  async fn main() -> anthropic::Result<()> {
      let client = Client::from_env()?;

      let feedback_text = "Great product, but the delivery was slow.";
      let question = MessageParam::user(format!("Classify this feedback: {feedback_text}"));
      let params = MessageCreateParams::builder()
          .model(Model::ClaudeOpus5_6)
          .max_tokens(1024)
          .messages([question])
          .build();
      let response = client.messages().parse::<Classification>(params).await?;
      println!("{:#?}", response.parsed_output?);
      Ok(())
  }
  ```
</CodeGroup>
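
The schema above accepts any string for `category` and `sentiment` and any number for `confidence`. The following is a minimal sketch of a tighter version, assuming `enum` is among the supported features (confirm this in the [schema rules](https://platform.claude.com/docs/en/build-with-claude/structured-outputs/schema-rules)) and that you expect `confidence` on a 0 to 1 scale. The label lists, the `0.7` threshold, the `needs_review` helper, and the sample JSON are hypothetical.

```python
import json

# Hypothetical label sets; replace them with your own.
CATEGORIES = ["product", "shipping", "billing", "other"]
SENTIMENTS = ["positive", "neutral", "negative", "mixed"]

# Same shape as the request above, with enum added (assumed to be supported).
output_config = {
    "format": {
        "type": "json_schema",
        "schema": {
            "type": "object",
            "properties": {
                "category": {"type": "string", "enum": CATEGORIES},
                "confidence": {"type": "number"},
                "tags": {"type": "array", "items": {"type": "string"}},
                "sentiment": {"type": "string", "enum": SENTIMENTS},
            },
            "required": ["category", "confidence", "tags", "sentiment"],
            "additionalProperties": False,
        },
    }
}


def needs_review(response_text: str, threshold: float = 0.7) -> bool:
    """Hypothetical helper: flag results that a person should check."""
    confidence = json.loads(response_text)["confidence"]
    # The schema sets no range, so treat values outside 0 to 1 as suspect.
    if not 0.0 <= confidence <= 1.0:
        return True
    return confidence < threshold


# Hand-written sample, not real model output.
sample = (
    '{"category": "shipping", "confidence": 0.55,'
    ' "tags": ["delivery"], "sentiment": "positive"}'
)
print(needs_review(sample))  # True
```

An `other` label gives Claude somewhere to put feedback that fits none of your categories. Claude writes the `confidence` value itself, so consider tuning any threshold against feedback you have labeled.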

## Next steps

<CardGroup cols={2}>
  <Card title="Structured outputs schema rules" icon="check" href="https://platform.claude.com/docs/en/build-with-claude/structured-outputs/schema-rules">
    Supported JSON Schema features, property order, complexity limits, and schema compilation.
  </Card>

  <Card title="Troubleshooting structured outputs" icon="wrench" href="https://platform.claude.com/docs/en/build-with-claude/structured-outputs/troubleshooting">
    Fix cut-off JSON, schema errors, and unexpected values.
  </Card>
</CardGroup>