---
title: Extracting data with structured outputs
url: https://platform.claude.com/docs/en/build-with-claude/structured-outputs/extract-data
description: Extract invoice fields from unstructured text into JSON that matches a schema.
featureMetadata:
  status: stable
  zdr:
    eligibility: qualified
    note: "Restrictions apply to [Covered Models](https://platform.claude.com/docs/en/manage-claude/api-and-data-retention#model-specific-data-retention-requirements). Your prompts and Claude's outputs are not stored. Only the JSON schema is cached, for up to 24 hours since last use. This also covers strict tool use (`strict: true` on tools), which uses the same grammar pipeline."
  supportedModels:
    - claude-fable-5-2
    - claude-mythos-5-2
    - claude-fable-5-1
    - claude-mythos-5-1
    - claude-fable-5
    - claude-mythos-5
    - claude-mythos-preview
    - claude-opus-5-6
    - claude-opus-5-5
    - claude-opus-5
    - claude-sonnet-5-6
    - claude-sonnet-5-5
    - claude-sonnet-5
    - claude-haiku-5-5
    - claude-haiku-4-5-20251001
    - claude-opus-4-8
    - claude-opus-4-7
    - claude-opus-4-6
    - claude-sonnet-4-6
    - claude-opus-4-5-20251101
  supportedPlatforms:
    Claude API: stable
    Amazon Bedrock: stable
    Amazon Bedrock (bedrock-runtime): stable
    Claude Platform on AWS: stable
    Claude Models on Google Cloud (Anthropic managed): stable
    Claude Models on Google Cloud (Google managed): stable
    Microsoft Foundry: stable
---

[Structured outputs](https://platform.claude.com/docs/en/build-with-claude/structured-outputs) make Claude's response follow a JSON schema that you send with the request. Use them to turn unstructured text, such as an invoice, into fields that your code can read.
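
The following minimal sketch shows what reading those fields can look like. It makes no API call: the two-field `schema` and the hand-written `response_text` are hypothetical stand-ins, and the sketch assumes the response is complete and matches the schema.

```python
import json

# Hypothetical schema with two required fields.
schema = {
    "type": "object",
    "properties": {
        "invoice_number": {"type": "string"},
        "total_amount": {"type": "number"},
    },
    "required": ["invoice_number", "total_amount"],
    "additionalProperties": False,
}

# Hypothetical response text, written by hand to match the schema.
response_text = '{"invoice_number": "12345", "total_amount": 500.0}'

# Parse the JSON, then look up each required field by name.
fields = json.loads(response_text)
for name in schema["required"]:
    print(f"{name}: {fields[name]}")
```

When the text matches the schema, each required field is present with its declared type, so the code reads values by key instead of searching free-form text.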

## Extract invoice fields

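This request extracts the invoice number, date, customer name, line items, and total from the text of an invoice. The cURL, CLI, C#, and Go examples write the JSON schema by hand. The other SDK examples derive it from a type definition and return a parsed object: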

<CodeGroup>
  <CodeGroupItem>
    This request sends the access token from your [CLI sign-in](https://platform.claude.com/docs/en/manage-claude/authentication#sign-in-with-the-cli). A workload, such as a CI job, uses a token from [Workload Identity Federation](https://platform.claude.com/docs/en/manage-claude/workload-identity-federation#authenticate-from-your-workload) instead. If you have a Developer API key, [send the key in place of the token](https://platform.claude.com/docs/en/manage-claude/api-keys#run-the-docs-samples-with-a-key).

    ```bash cURL
    curl https://api.anthropic.com/v1/messages \
      -H "content-type: application/json" \
      -H "Authorization: Bearer $(ant auth print-credentials --access-token)" \
      -H "anthropic-version: 2026-10-21" \
      -d '{
        "model": "claude-opus-5-6",
        "max_tokens": 4096,
        "messages": [
          {
            "role": "user",
            "content": "Extract invoice data from: Invoice #12345, Date: 2024-01-15, Customer: Acme Corp, 2 widgets at $150.00 each, 1 setup fee at $200.00, Total: $500.00"
          }
        ],
        "output_config": {
          "format": {
            "type": "json_schema",
            "schema": {
              "type": "object",
              "properties": {
                "invoice_number": {"type": "string"},
                "date": {"type": "string"},
                "total_amount": {"type": "number"},
                "line_items": {
                  "type": "array",
                  "items": {
                    "type": "object",
                    "properties": {
                      "description": {"type": "string"},
                      "quantity": {"type": "number"},
                      "unit_price": {"type": "number"}
                    },
                    "required": ["description", "quantity", "unit_price"],
                    "additionalProperties": false
                  }
                },
                "customer_name": {"type": "string"}
              },
              "required": ["invoice_number", "date", "total_amount", "line_items", "customer_name"],
              "additionalProperties": false
            }
          }
        }
      }'
    ```
  </CodeGroupItem>

  ```bash CLI
  ant messages create <<'YAML'
  model: claude-opus-5-6
  max_tokens: 4096
  messages:
    - role: user
      content: |
        Extract invoice data from:
        Invoice #12345
        Date: 2024-01-15
        Customer: Acme Corp
        2 widgets at $150.00 each
        1 setup fee at $200.00
        Total: $500.00
  output_config:
    format:
      type: json_schema
      schema:
        type: object
        properties:
          invoice_number: {type: string}
          date: {type: string}
          total_amount: {type: number}
          line_items:
            type: array
            items:
              type: object
              properties:
                description: {type: string}
                quantity: {type: number}
                unit_price: {type: number}
              required: [description, quantity, unit_price]
              additionalProperties: false
          customer_name: {type: string}
        required: [invoice_number, date, total_amount, line_items, customer_name]
        additionalProperties: false
  YAML
  ```

  ```python Python
  import anthropic
  from pydantic import BaseModel


  class LineItem(BaseModel):
      description: str
      quantity: float
      unit_price: float


  class Invoice(BaseModel):
      invoice_number: str
      date: str
      total_amount: float
      line_items: list[LineItem]
      customer_name: str


  client = anthropic.Anthropic()
  invoice_text = """
  Invoice #12345
  Date: 2024-01-15
  Customer: Acme Corp
  2 widgets at $150.00 each
  1 setup fee at $200.00
  Total: $500.00
  """

  response = client.messages.parse(
      model="claude-opus-5-6",
      max_tokens=4096,
      output_format=Invoice,
      messages=[
          {"role": "user", "content": f"Extract invoice data from: {invoice_text}"}
      ],
  )

  print(response.parsed_output)
  ```

  ```typescript TypeScript
  import Anthropic from "@anthropic-ai/sdk";
  import { z } from "zod";
  import { zodOutputFormat } from "@anthropic-ai/sdk/helpers/zod";

  const client = new Anthropic();

  const LineItemSchema = z.object({
    description: z.string(),
    quantity: z.number(),
    unit_price: z.number()
  });

  const InvoiceSchema = z.object({
    invoice_number: z.string(),
    date: z.string(),
    total_amount: z.number(),
    line_items: z.array(LineItemSchema),
    customer_name: z.string()
  });

  const invoiceText = `
  Invoice #12345
  Date: 2024-01-15
  Customer: Acme Corp
  2 widgets at $150.00 each
  1 setup fee at $200.00
  Total: $500.00
  `;

  const response = await client.messages.parse({
    model: "claude-opus-5-6",
    max_tokens: 4096,
    output_config: { format: zodOutputFormat(InvoiceSchema) },
    messages: [{ role: "user", content: `Extract invoice data from: ${invoiceText}` }]
  });
  console.log(response.parsed_output);
  ```

  ```csharp C#
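  using System;
  using System.Collections.Generic;
  using System.Text.Json;
  using Anthropic;
  using Anthropic.Models.Messages;

  AnthropicClient client = new();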

  string invoiceText = """
      Invoice #12345
      Date: 2024-01-15
      Customer: Acme Corp
      2 widgets at $150.00 each
      1 setup fee at $200.00
      Total: $500.00
      """;

  var parameters = new MessageCreateParams
  {
      Model = Model.ClaudeOpus5_6,
      MaxTokens = 4096,
      OutputConfig = new OutputConfig
      {
          Format = new JsonOutputFormat
          {
              Schema = new Dictionary<string, JsonElement>
              {
                  ["type"] = JsonSerializer.SerializeToElement("object"),
                  ["properties"] = JsonSerializer.SerializeToElement(new
                  {
                      invoice_number = new { type = "string" },
                      date = new { type = "string" },
                      total_amount = new { type = "number" },
                      line_items = new
                      {
                          type = "array",
                          items = new
                          {
                              type = "object",
                              properties = new
                              {
                                  description = new { type = "string" },
                                  quantity = new { type = "number" },
                                  unit_price = new { type = "number" },
                              },
                              required = new[] { "description", "quantity", "unit_price" },
                              additionalProperties = false,
                          },
                      },
                      customer_name = new { type = "string" },
                  }),
                  ["required"] = JsonSerializer.SerializeToElement(new[] { "invoice_number", "date", "total_amount", "line_items", "customer_name" }),
                  ["additionalProperties"] = JsonSerializer.SerializeToElement(false),
              },
          },
      },
      Messages = [new UserMessageParam { Content = $"Extract invoice data from: {invoiceText}" }]
  };

  var message = await client.Messages.Create(parameters);
  Console.WriteLine(message);
  ```

  ```go Go
  client := anthropic.NewClient()

  invoiceText := `
  Invoice #12345
  Date: 2024-01-15
  Customer: Acme Corp
  2 widgets at $150.00 each
  1 setup fee at $200.00
  Total: $500.00
  `

  schema := map[string]any{
  	"type":                 "object",
  	"additionalProperties": false,
  	"properties": map[string]any{
  		"invoice_number": map[string]any{"type": "string"},
  		"date":           map[string]any{"type": "string"},
  		"total_amount":   map[string]any{"type": "number"},
  		"line_items": map[string]any{
  			"type": "array",
  			"items": map[string]any{
  				"type":                 "object",
  				"additionalProperties": false,
  				"properties": map[string]any{
  					"description": map[string]any{"type": "string"},
  					"quantity":    map[string]any{"type": "number"},
  					"unit_price":  map[string]any{"type": "number"},
  				},
  				"required": []string{"description", "quantity", "unit_price"},
  			},
  		},
  		"customer_name": map[string]any{"type": "string"},
  	},
  	"required": []string{"invoice_number", "date", "total_amount", "line_items", "customer_name"},
  }

  response, err := client.Messages.New(context.TODO(), anthropic.MessageNewParams{
  	Model:     anthropic.ModelClaudeOpus5_6,
  	MaxTokens: 4096,
  	OutputConfig: anthropic.OutputConfigParam{
  		Format: anthropic.JSONOutputFormatParam{
  			Schema: schema,
  		},
  	},
  	Messages: []anthropic.MessageParam{
  		anthropic.NewUserMessage(anthropic.NewTextBlock(fmt.Sprintf("Extract invoice data from: %s", invoiceText))),
  	},
  })
  if err != nil {
  	log.Fatal(err)
  }
  for _, block := range response.Content {
  	switch variant := block.AsAny().(type) {
  	case anthropic.TextBlock:
  		fmt.Println(variant.Text)
  	}
  }
  ```

  ```java Java
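  import com.anthropic.client.AnthropicClient;
  import com.anthropic.client.okhttp.AnthropicOkHttpClient;
  import com.anthropic.models.messages.MessageCreateParams;
  import com.anthropic.models.messages.Model;
  import com.anthropic.models.messages.StructuredMessage;
  import com.anthropic.models.messages.StructuredMessageCreateParams;
  import com.fasterxml.jackson.annotation.JsonProperty;
  import java.util.List;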

  static class LineItem {
      @JsonProperty("description")
      public String description;

      @JsonProperty("quantity")
      public double quantity;

      @JsonProperty("unit_price")
      public double unitPrice;
  }

  static class Invoice {
      @JsonProperty("invoice_number")
      public String invoiceNumber;

      @JsonProperty("date")
      public String date;

      @JsonProperty("total_amount")
      public double totalAmount;

      @JsonProperty("line_items")
      public List<LineItem> lineItems;

      @JsonProperty("customer_name")
      public String customerName;
  }

  void main() {
      AnthropicClient client = AnthropicOkHttpClient.fromEnv();

      String invoiceText = """
          Invoice #12345
          Date: 2024-01-15
          Customer: Acme Corp
          2 widgets at $150.00 each
          1 setup fee at $200.00
          Total: $500.00
          """;

      StructuredMessageCreateParams<Invoice> params = MessageCreateParams.builder()
          .model(Model.CLAUDE_OPUS_5_6)
          .maxTokens(4096L)
          .outputConfig(Invoice.class)
          .addUserMessage("Extract invoice data from: " + invoiceText)
          .build();

      StructuredMessage<Invoice> response = client.messages().create(params);
      Invoice invoice = response.content().stream()
          .flatMap(block -> block.text().stream())
          .findFirst().orElseThrow().text();
      IO.println("Invoice " + invoice.invoiceNumber + ": $" + invoice.totalAmount);
      for (LineItem item : invoice.lineItems) {
          IO.println(item.quantity + " x " + item.description);
      }
  }
  ```

  ```php PHP
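  <?php

  // Assumes the SDK is installed with Composer.
  require_once __DIR__ . '/vendor/autoload.php';

  use Anthropic\Client;
  use Anthropic\Lib\Attributes\Constrained;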
  use Anthropic\Lib\Concerns\StructuredOutputModelTrait;
  use Anthropic\Lib\Contracts\StructuredOutputModel;

  $client = new Client();

  class LineItem implements StructuredOutputModel
  {
      use StructuredOutputModelTrait;

      public string $description;
      public float $quantity;
      public float $unit_price;
  }

  class Invoice implements StructuredOutputModel
  {
      use StructuredOutputModelTrait;

      public string $invoice_number;
      public string $date;
      public float $total_amount;
      #[Constrained(itemClass: LineItem::class)]
      public array $line_items;
      public string $customer_name;
  }

  $invoiceText = <<<'TEXT'
  Invoice #12345
  Date: 2024-01-15
  Customer: Acme Corp
  2 widgets at $150.00 each
  1 setup fee at $200.00
  Total: $500.00
  TEXT;

  $message = $client->messages->create(
      maxTokens: 4096,
      messages: [
          ['role' => 'user', 'content' => "Extract invoice data from: $invoiceText"]
      ],
      model: 'claude-opus-5-6',
      outputConfig: ['format' => Invoice::class],
  );

  $invoice = $message->parsedOutput();
  if ($invoice instanceof Invoice) {
      echo "Invoice {$invoice->invoice_number}: \${$invoice->total_amount}\n";
      foreach ($invoice->line_items as $item) {
          echo "{$item->quantity} x {$item->description}\n";
      }
  }
  ```

  ```ruby Ruby
  require "anthropic"

  client = Anthropic::Client.new

  class LineItem < Anthropic::BaseModel
    required :description, String
    required :quantity, Float
    required :unit_price, Float
  end

  class Invoice < Anthropic::BaseModel
    required :invoice_number, String
    required :date, String
    required :total_amount, Float
    required :line_items, Anthropic::ArrayOf[LineItem]
    required :customer_name, String
  end

  invoice_text = <<~TEXT
    Invoice #12345
    Date: 2024-01-15
    Customer: Acme Corp
    2 widgets at $150.00 each
    1 setup fee at $200.00
    Total: $500.00
  TEXT

  message = client.messages.create(
    model: Anthropic::Model::CLAUDE_OPUS_5_6,
    max_tokens: 4096,
    output_config: { format: Invoice },
    messages: [
      { role: "user", content: "Extract invoice data from: #{invoice_text}" }
    ]
  )

  invoice = message.parsed_output
  puts "Invoice #{invoice.invoice_number}: $#{invoice.total_amount}"
  invoice.line_items.each { |item| puts "#{item.quantity} x #{item.description}" }
  ```

  ```rust Rust
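  // cargo add anthropic schemars serde tokio --features anthropic/schemars,serde/derive,tokio/macros,tokio/rt-multi-thread
  // Also import Client, MessageCreateParams, MessageParam, and Model from the anthropic crate.
  use schemars::JsonSchema;
  use serde::Deserialize;
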
  #[derive(Debug, Deserialize, JsonSchema)]
  struct LineItem {
      description: String,
      quantity: f64,
      unit_price: f64,
  }

  #[derive(Debug, Deserialize, JsonSchema)]
  struct Invoice {
      invoice_number: String,
      date: String,
      total_amount: f64,
      line_items: Vec<LineItem>,
      customer_name: String,
  }

  const INVOICE_TEXT: &str = "\
  Invoice #12345
  Date: 2024-01-15
  Customer: Acme Corp
  2 widgets at $150.00 each
  1 setup fee at $200.00
  Total: $500.00
  ";

  #[tokio::main]
  async fn main() -> anthropic::Result<()> {
      let client = Client::from_env()?;

      let question = MessageParam::user(format!("Extract invoice data from: {INVOICE_TEXT}"));
      let params = MessageCreateParams::builder()
          .model(Model::ClaudeOpus5_6)
          .max_tokens(4096)
          .messages([question])
          .build();
      let response = client.messages().parse::<Invoice>(params).await?;
      println!("{:#?}", response.parsed_output?);
      Ok(())
  }
  ```
</CodeGroup>
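
The examples that write the schema by hand leave parsing to you, and a schema constrains the shape of the output, not whether the extracted values agree with each other. The following minimal sketch parses a raw response and checks the line items against the total. It assumes the JSON arrives in the first `text` content block and that a `stop_reason` of `max_tokens` signals cut-off output. The `read_invoice` and `totals_match` helpers and the hand-written `message` value are hypothetical.

```python
import json
from decimal import Decimal


def read_invoice(message: dict) -> dict:
    """Hypothetical helper: parse the JSON in the first text block."""
    # Assumption: max_tokens means the JSON may be incomplete.
    if message["stop_reason"] == "max_tokens":
        raise ValueError("Response hit max_tokens, so the JSON may be cut off")
    text = next(b["text"] for b in message["content"] if b["type"] == "text")
    # Parse decimal numbers as Decimal to avoid float rounding on amounts.
    return json.loads(text, parse_float=Decimal)


def totals_match(invoice: dict) -> bool:
    """Hypothetical helper: compare the sum of line items with the total."""
    computed = sum(i["quantity"] * i["unit_price"] for i in invoice["line_items"])
    return computed == invoice["total_amount"]


# Hypothetical response, written by hand from the sample invoice.
message = {
    "stop_reason": "end_turn",
    "content": [
        {
            "type": "text",
            "text": """{
                "invoice_number": "12345",
                "date": "2024-01-15",
                "total_amount": 500.00,
                "line_items": [
                    {"description": "widgets", "quantity": 2, "unit_price": 150.00},
                    {"description": "setup fee", "quantity": 1, "unit_price": 200.00}
                ],
                "customer_name": "Acme Corp"
            }""",
        }
    ],
}

invoice = read_invoice(message)
print(totals_match(invoice))  # True: 2 * 150.00 + 1 * 200.00 equals 500.00
```

This check suits invoices whose total is the plain sum of the line items. For invoices with tax or discounts, add those fields to the schema and include them in the sum.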

## Next steps

<CardGroup cols={2}>
  <Card title="Structured outputs schema rules" icon="check" href="https://platform.claude.com/docs/en/build-with-claude/structured-outputs/schema-rules">
    Supported JSON Schema features, property order, complexity limits, and schema compilation.
  </Card>

  <Card title="Troubleshooting structured outputs" icon="wrench" href="https://platform.claude.com/docs/en/build-with-claude/structured-outputs/troubleshooting">
    Fix cut-off JSON, schema errors, and unexpected values.
  </Card>
</CardGroup>