---
title: Formatting API responses with structured outputs
url: https://platform.claude.com/docs/en/build-with-claude/structured-outputs/format-api-responses
description: Generate an API-ready response body in JSON that matches a schema.
featureMetadata:
  status: stable
  zdr:
    eligibility: qualified
    note: "Restrictions apply to [Covered Models](https://platform.claude.com/docs/en/manage-claude/api-and-data-retention#model-specific-data-retention-requirements). Your prompts and Claude's outputs are not stored. Only the JSON schema is cached, for up to 24 hours since last use. This also covers strict tool use (`strict: true` on tools), which uses the same grammar pipeline."
  supportedModels:
    - claude-fable-5-2
    - claude-mythos-5-2
    - claude-fable-5-1
    - claude-mythos-5-1
    - claude-fable-5
    - claude-mythos-5
    - claude-mythos-preview
    - claude-opus-5-6
    - claude-opus-5-5
    - claude-opus-5
    - claude-sonnet-5-6
    - claude-sonnet-5-5
    - claude-sonnet-5
    - claude-haiku-5-5
    - claude-haiku-4-5-20251001
    - claude-opus-4-8
    - claude-opus-4-7
    - claude-opus-4-6
    - claude-sonnet-4-6
    - claude-opus-4-5-20251101
  supportedPlatforms:
    Claude API: stable
    Amazon Bedrock: stable
    Amazon Bedrock (bedrock-runtime): stable
    Claude Platform on AWS: stable
    Claude Models on Google Cloud (Anthropic managed): stable
    Claude Models on Google Cloud (Google managed): stable
    Microsoft Foundry: stable
---

[Structured outputs](https://platform.claude.com/docs/en/build-with-claude/structured-outputs) constrain Claude’s response to a JSON schema that you send with the request. Use them when Claude’s answer must have the fixed fields and types of an API response body.
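
To show what following a schema means in practice, here is a minimal local sketch. It assumes a schema that uses only `type`, `properties`, `items`, `required`, and `additionalProperties`. The `matches` helper and the sample bodies are hypothetical. The helper checks finished values after the fact, so it illustrates the rules but isn't how the API enforces them.

```python
# Python types for the three JSON Schema types this sketch handles.
TYPES = {"object": dict, "array": list, "string": str}


def matches(schema: dict, value: object) -> bool:
    """Hypothetical helper: check a value against a small JSON Schema subset."""
    kind = schema["type"]
    if not isinstance(value, TYPES[kind]):
        return False
    if kind == "array":
        return all(matches(schema["items"], item) for item in value)
    if kind == "object":
        props = schema.get("properties", {})
        # Every key listed in "required" must be present.
        if any(key not in value for key in schema.get("required", [])):
            return False
        # "additionalProperties": false rejects keys the schema doesn't declare.
        if schema.get("additionalProperties") is False and not set(value) <= set(props):
            return False
        return all(matches(props[k], v) for k, v in value.items() if k in props)
    return True


schema = {
    "type": "object",
    "properties": {
        "status": {"type": "string"},
        "errors": {"type": "array", "items": {"type": "string"}},
    },
    "required": ["status"],
    "additionalProperties": False,
}

# Hypothetical bodies.
print(matches(schema, {"status": "error"}))  # True: errors is optional
print(matches(schema, {"errors": []}))  # False: status is missing
print(matches(schema, {"status": "ok", "debug": "x"}))  # False: undeclared key
```

A schema like this fixes the shape, not the wording: any string satisfies `"type": "string"`.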

## Generate an API-ready response

This request asks for a response body with `status`, `data`, `errors`, and `metadata` fields. The JSON schema leaves `errors` out of its `required` list, so Claude can omit that field:

<CodeGroup>
  <CodeGroupItem>
    This request sends the access token from your [CLI sign-in](https://platform.claude.com/docs/en/manage-claude/authentication#sign-in-with-the-cli). A workload, such as a CI job, uses a token from [Workload Identity Federation](https://platform.claude.com/docs/en/manage-claude/workload-identity-federation#authenticate-from-your-workload) instead. If you have a Developer API key, [send the key in place of the token](https://platform.claude.com/docs/en/manage-claude/api-keys#run-the-docs-samples-with-a-key).

    ```bash cURL
    curl https://api.anthropic.com/v1/messages \
      -H "content-type: application/json" \
      -H "Authorization: Bearer $(ant auth print-credentials --access-token)" \
      -H "anthropic-version: 2026-10-21" \
      -d '{
        "model": "claude-opus-5-6",
        "max_tokens": 1024,
        "messages": [
          {
            "role": "user",
            "content": "Write an API response: request req_2abc3def has an invalid email."
          }
        ],
        "output_config": {
          "format": {
            "type": "json_schema",
            "schema": {
              "type": "object",
              "properties": {
                "status": {"type": "string"},
                "data": {
                  "type": "object",
                  "properties": {"message": {"type": "string"}},
                  "required": ["message"],
                  "additionalProperties": false
                },
                "errors": {
                  "type": "array",
                  "items": {
                    "type": "object",
                    "properties": {
                      "code": {"type": "string"},
                      "detail": {"type": "string"}
                    },
                    "required": ["code", "detail"],
                    "additionalProperties": false
                  }
                },
                "metadata": {
                  "type": "object",
                  "properties": {"request_id": {"type": "string"}},
                  "required": ["request_id"],
                  "additionalProperties": false
                }
              },
              "required": ["status", "data", "metadata"],
              "additionalProperties": false
            }
          }
        }
      }'
    ```
  </CodeGroupItem>

  ```bash CLI
  ant messages create <<'YAML'
  model: claude-opus-5-6
  max_tokens: 1024
  output_config:
    format:
      type: json_schema
      schema:
        type: object
        properties:
          status:
            type: string
          data:
            type: object
            properties:
              message:
                type: string
            required:
              - message
            additionalProperties: false
          errors:
            type: array
            items:
              type: object
              properties:
                code:
                  type: string
                detail:
                  type: string
              required:
                - code
                - detail
              additionalProperties: false
          metadata:
            type: object
            properties:
              request_id:
                type: string
            required:
              - request_id
            additionalProperties: false
        required:
          - status
          - data
          - metadata
        additionalProperties: false
  messages:
    - role: user
      content: "Write an API response: request req_2abc3def has an invalid email."
  YAML
  ```

  ```python Python
  from anthropic import Anthropic
  from pydantic import BaseModel

  client = Anthropic()


  class Payload(BaseModel):
      message: str


  class APIError(BaseModel):
      code: str
      detail: str


  class Metadata(BaseModel):
      request_id: str


  class APIResponse(BaseModel):
      status: str
      data: Payload
      errors: list[APIError] | None = None  # Optional: defaults to None
      metadata: Metadata


  response = client.messages.parse(
      model="claude-opus-5-6",
      max_tokens=1024,
      output_format=APIResponse,
      messages=[
          {
              "role": "user",
              "content": "Write an API response: request req_2abc3def has an invalid email.",
          }
      ],
  )

  # parsed_output holds the response parsed into an APIResponse
  print(response.parsed_output)
  ```

  ```typescript TypeScript
  import Anthropic from "@anthropic-ai/sdk";
  import { z } from "zod";
  import { zodOutputFormat } from "@anthropic-ai/sdk/helpers/zod";

  const client = new Anthropic();

  const APIResponseSchema = z.object({
    status: z.string(),
    data: z.object({ message: z.string() }),
    errors: z.array(z.object({ code: z.string(), detail: z.string() })).optional(),
    metadata: z.object({ request_id: z.string() })
  });

  const response = await client.messages.parse({
    model: "claude-opus-5-6",
    max_tokens: 1024,
    output_config: { format: zodOutputFormat(APIResponseSchema) },
    messages: [
      {
        role: "user",
        content: "Write an API response: request req_2abc3def has an invalid email."
      }
    ]
  });

  console.log(response.parsed_output);
  ```

  ```csharp C#
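  using System;
  using System.Collections.Generic;
  using System.Text.Json;
  using Anthropic;
  using Anthropic.Models.Messages;

  AnthropicClient client = new();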

  var parameters = new MessageCreateParams
  {
      Model = Model.ClaudeOpus5_6,
      MaxTokens = 1024,
      Messages =
      [
          new UserMessageParam
          {
              Content = "Write an API response: request req_2abc3def has an invalid email.",
          },
      ],
      OutputConfig = new OutputConfig
      {
          Format = new JsonOutputFormat
          {
              Schema = new Dictionary<string, JsonElement>
              {
                  ["type"] = JsonSerializer.SerializeToElement("object"),
                  ["properties"] = JsonSerializer.SerializeToElement(new
                  {
                      status = new { type = "string" },
                      data = new
                      {
                          type = "object",
                          properties = new { message = new { type = "string" } },
                          required = new[] { "message" },
                          additionalProperties = false,
                      },
                      errors = new
                      {
                          type = "array",
                          items = new
                          {
                              type = "object",
                              properties = new
                              {
                                  code = new { type = "string" },
                                  detail = new { type = "string" },
                              },
                              required = new[] { "code", "detail" },
                              additionalProperties = false,
                          },
                      },
                      metadata = new
                      {
                          type = "object",
                          properties = new { request_id = new { type = "string" } },
                          required = new[] { "request_id" },
                          additionalProperties = false,
                      },
                  }),
                  ["required"] = JsonSerializer.SerializeToElement(new[] { "status", "data", "metadata" }),
                  ["additionalProperties"] = JsonSerializer.SerializeToElement(false),
              },
          },
      },
  };

  var message = await client.Messages.Create(parameters);
  // Prints the whole message; the JSON body is in its text content block
  Console.WriteLine(message);
  ```

  ```go Go
  package main

  import (
  	"context"
  	"fmt"
  	"log"

  	"github.com/anthropics/anthropic-sdk-go/v2"
  )

  func main() {
  	client := anthropic.NewClient()

  	response, err := client.Messages.New(context.TODO(), anthropic.MessageNewParams{
  		Model:     anthropic.ModelClaudeOpus5_6,
  		MaxTokens: 1024,
  		OutputConfig: anthropic.OutputConfigParam{
  			Format: anthropic.JSONOutputFormatParam{
  				Schema: map[string]any{
  					"type":                 "object",
  					"additionalProperties": false,
  					"properties": map[string]any{
  						"status": map[string]any{
  							"type": "string",
  						},
  						"data": map[string]any{
  							"type":                 "object",
  							"additionalProperties": false,
  							"properties": map[string]any{
  								"message": map[string]any{"type": "string"},
  							},
  							"required": []string{"message"},
  						},
  						"errors": map[string]any{
  							"type": "array",
  							"items": map[string]any{
  								"type":                 "object",
  								"additionalProperties": false,
  								"properties": map[string]any{
  									"code":   map[string]any{"type": "string"},
  									"detail": map[string]any{"type": "string"},
  								},
  								"required": []string{"code", "detail"},
  							},
  						},
  						"metadata": map[string]any{
  							"type":                 "object",
  							"additionalProperties": false,
  							"properties": map[string]any{
  								"request_id": map[string]any{"type": "string"},
  							},
  							"required": []string{"request_id"},
  						},
  					},
  					// "errors" is not listed, so it is optional
  					"required": []string{"status", "data", "metadata"},
  				},
  			},
  		},
  		Messages: []anthropic.MessageParam{
  			anthropic.NewUserMessage(anthropic.NewTextBlock(
  				"Write an API response: request req_2abc3def has an invalid email.",
  			)),
  		},
  	})
  	if err != nil {
  		log.Fatal(err)
  	}
  	// The JSON body arrives as the text of a text block
  	for _, block := range response.Content {
  		switch variant := block.AsAny().(type) {
  		case anthropic.TextBlock:
  			fmt.Println(variant.Text)
  		}
  	}
  }
  ```

  ```java Java
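  import com.anthropic.client.AnthropicClient;
  import com.anthropic.client.okhttp.AnthropicOkHttpClient;
  import com.anthropic.models.messages.MessageCreateParams;
  import com.anthropic.models.messages.Model;
  import com.anthropic.models.messages.StructuredMessage;
  import com.anthropic.models.messages.StructuredMessageCreateParams;
  import com.fasterxml.jackson.annotation.JsonProperty;
  import java.util.List;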

  static class Payload {
      @JsonProperty("message")
      public String message;
  }

  static class APIError {
      @JsonProperty("code")
      public String code;

      @JsonProperty("detail")
      public String detail;
  }

  static class Metadata {
      @JsonProperty("request_id")
      public String requestId;
  }

  static class APIResponse {
      @JsonProperty("status")
      public String status;

      @JsonProperty("data")
      public Payload data;

      @JsonProperty("errors")
      public List<APIError> errors;

      @JsonProperty("metadata")
      public Metadata metadata;
  }

  void main() {
      AnthropicClient client = AnthropicOkHttpClient.fromEnv();

      StructuredMessageCreateParams<APIResponse> params = MessageCreateParams.builder()
          .model(Model.CLAUDE_OPUS_5_6)
          .maxTokens(1024L)
          .outputConfig(APIResponse.class)
          .addUserMessage("Write an API response: request req_2abc3def has an invalid email.")
          .build();

      StructuredMessage<APIResponse> response = client.messages().create(params);
      // The first text block holds the body, deserialized into APIResponse
      APIResponse result = response.content().stream()
          .flatMap(block -> block.text().stream())
          .findFirst().orElseThrow().text();
      IO.println(result.status + ": " + result.data.message);
  }
  ```

  ```php PHP
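  <?php

  // Assumes the SDK was installed with Composer in this directory
  require_once __DIR__ . '/vendor/autoload.php';

  use Anthropic\Client;
  use Anthropic\Lib\Attributes\Constrained;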
  use Anthropic\Lib\Concerns\StructuredOutputModelTrait;
  use Anthropic\Lib\Contracts\StructuredOutputModel;

  $client = new Client();

  class Payload implements StructuredOutputModel
  {
      use StructuredOutputModelTrait;

      public string $message;
  }

  class APIError implements StructuredOutputModel
  {
      use StructuredOutputModelTrait;

      public string $code;
      public string $detail;
  }

  class Metadata implements StructuredOutputModel
  {
      use StructuredOutputModelTrait;

      public string $request_id;
  }

  class APIResponse implements StructuredOutputModel
  {
      use StructuredOutputModelTrait;

      public string $status;
      public Payload $data;
      #[Constrained(itemClass: APIError::class)]
      public ?array $errors;
      public Metadata $metadata;
  }

  $message = $client->messages->create(
      maxTokens: 1024,
      messages: [
          [
              'role' => 'user',
              'content' => 'Write an API response: request req_2abc3def has an invalid email.',
          ],
      ],
      model: 'claude-opus-5-6',
      outputConfig: ['format' => APIResponse::class],
  );

  $result = $message->parsedOutput();
  if ($result instanceof APIResponse) {
      echo "{$result->status}: {$result->data->message}\n";
  }
  ```

  ```ruby Ruby
  require "anthropic"

  client = Anthropic::Client.new

  class Payload < Anthropic::BaseModel
    required :message, String
  end

  class APIError < Anthropic::BaseModel
    required :code, String
    required :detail, String
  end

  class Metadata < Anthropic::BaseModel
    required :request_id, String
  end

  class APIResponse < Anthropic::BaseModel
    required :status, String
    required :data, Payload
    optional :errors, Anthropic::ArrayOf[APIError]
    required :metadata, Metadata
  end

  message = client.messages.create(
    model: Anthropic::Model::CLAUDE_OPUS_5_6,
    max_tokens: 1024,
    output_config: { format: APIResponse },
    messages: [
      { role: "user", content: "Write an API response: request req_2abc3def has an invalid email." }
    ]
  )
  puts message.parsed_output
  ```

  ```rust Rust
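  // cargo add anthropic schemars serde tokio --features anthropic/schemars,serde/derive,tokio/full
  // Also bring Client, MessageCreateParams, MessageParam, and Model into scope
  // from the anthropic crate.
  use schemars::JsonSchema;
  use serde::Deserialize;
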
  #[derive(Debug, Deserialize, JsonSchema)]
  struct Payload {
      message: String,
  }

  #[derive(Debug, Deserialize, JsonSchema)]
  struct ApiError {
      code: String,
      detail: String,
  }

  #[derive(Debug, Deserialize, JsonSchema)]
  struct Metadata {
      request_id: String,
  }

  #[derive(Debug, Deserialize, JsonSchema)]
  struct ApiResponse {
      status: String,
      data: Payload,
      errors: Option<Vec<ApiError>>,
      metadata: Metadata,
  }

  #[tokio::main]
  async fn main() -> anthropic::Result<()> {
      let client = Client::from_env()?;

      let question =
          MessageParam::user("Write an API response: request req_2abc3def has an invalid email.");
      let params = MessageCreateParams::builder()
          .model(Model::ClaudeOpus5_6)
          .max_tokens(1024)
          .messages([question])
          .build();
      let response = client.messages().parse::<ApiResponse>(params).await?;
      println!("{:#?}", response.parsed_output?);
      Ok(())
  }
  ```
</CodeGroup>
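
With a raw request such as the cURL sample, the JSON body arrives as a string inside a text content block, so your code still has to extract and parse it. A minimal sketch of that step, assuming the HTTP response is already decoded into a dictionary: the helper names `extract_body` and `http_status`, the status code mapping, and the sample values are hypothetical, not output from a real request.

```python
import json


def extract_body(message: dict) -> dict:
    """Hypothetical helper: parse the JSON body out of a decoded response."""
    # Any other stop reason (such as "max_tokens" or "refusal") can leave
    # text that is cut off or doesn't match the schema.
    if message["stop_reason"] != "end_turn":
        raise ValueError(f"unexpected stop_reason: {message['stop_reason']}")
    text = next(b["text"] for b in message["content"] if b["type"] == "text")
    body = json.loads(text)
    # errors is optional, so turn a missing or null value into an empty list.
    body["errors"] = body.get("errors") or []
    return body


def http_status(body: dict) -> int:
    """Hypothetical mapping: any reported error becomes a 400."""
    return 400 if body["errors"] else 200


# Hand-written sample with only the response fields this sketch reads.
sample_text = json.dumps(
    {
        "status": "error",
        "data": {"message": "The request could not be processed."},
        "errors": [{"code": "invalid_email", "detail": "The email is invalid."}],
        "metadata": {"request_id": "req_2abc3def"},
    }
)
sample = {
    "stop_reason": "end_turn",
    "content": [{"type": "text", "text": sample_text}],
}

body = extract_body(sample)
print(http_status(body), body["metadata"]["request_id"])  # 400 req_2abc3def
```

The sketch branches on `errors` rather than `status` because the schema accepts any string for `status`, so its exact wording can differ between responses.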

## Next steps

<CardGroup cols={2}>
  <Card title="Structured outputs schema rules" icon="check" href="https://platform.claude.com/docs/en/build-with-claude/structured-outputs/schema-rules">
    Supported JSON Schema features, property order, complexity limits, and schema compilation.
  </Card>

  <Card title="Troubleshooting structured outputs" icon="wrench" href="https://platform.claude.com/docs/en/build-with-claude/structured-outputs/troubleshooting">
    Fix cut-off JSON, schema errors, and unexpected values.
  </Card>
</CardGroup>