---
title: Using a raw JSON schema for structured outputs
url: https://platform.claude.com/docs/en/build-with-claude/structured-outputs/raw-json-schema
description: Send a JSON schema from a file, an OpenAPI spec, or code that builds it at runtime.
featureMetadata:
  status: stable
  zdr:
    eligibility: qualified
    note: "Restrictions apply to [Covered Models](https://platform.claude.com/docs/en/manage-claude/api-and-data-retention#model-specific-data-retention-requirements). Your prompts and Claude's outputs are not stored. Only the JSON schema is cached, for up to 24 hours since last use. This also covers strict tool use (`strict: true` on tools), which uses the same grammar pipeline."
  supportedModels:
    - claude-fable-5-2
    - claude-mythos-5-2
    - claude-fable-5-1
    - claude-mythos-5-1
    - claude-fable-5
    - claude-mythos-5
    - claude-mythos-preview
    - claude-opus-5-6
    - claude-opus-5-5
    - claude-opus-5
    - claude-sonnet-5-6
    - claude-sonnet-5-5
    - claude-sonnet-5
    - claude-haiku-5-5
    - claude-haiku-4-5-20251001
    - claude-opus-4-8
    - claude-opus-4-7
    - claude-opus-4-6
    - claude-sonnet-4-6
    - claude-opus-4-5-20251101
  supportedPlatforms:
    Claude API: stable
    Amazon Bedrock: stable
    Amazon Bedrock (bedrock-runtime): stable
    Claude Platform on AWS: stable
    Claude Models on Google Cloud (Anthropic managed): stable
    Claude Models on Google Cloud (Google managed): stable
    Microsoft Foundry: stable
---

[Structured outputs](https://platform.claude.com/docs/en/build-with-claude/structured-outputs) make Claude’s response follow a JSON schema that you send with the request. Send the schema as plain JSON when it comes from a file, an OpenAPI spec, or code that builds it at runtime, rather than from a type defined in your programming language.
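
As a minimal sketch of the file and OpenAPI cases, the following Python loads a schema from disk and wraps it in the `output_config` shape that the request expects. The `load_output_config` helper, the `openapi.json` file name, and the `Contact` component are hypothetical, and the sketch assumes a JSON-encoded OpenAPI 3 document.

```python
import json
import tempfile
from pathlib import Path


def load_output_config(path, component=None):
    """Hypothetical helper: wrap a schema file in an output_config value."""
    document = json.loads(Path(path).read_text(encoding="utf-8"))
    # OpenAPI 3 keeps reusable schemas under components.schemas.
    # With no component name, treat the whole file as the schema.
    schema = document["components"]["schemas"][component] if component else document
    return {"format": {"type": "json_schema", "schema": schema}}


# Hypothetical OpenAPI fragment, written to a temporary file so the sketch runs alone.
spec = {
    "components": {
        "schemas": {
            "Contact": {
                "type": "object",
                "properties": {"name": {"type": "string"}},
                "required": ["name"],
                "additionalProperties": False,
            }
        }
    }
}

with tempfile.TemporaryDirectory() as directory:
    spec_path = Path(directory) / "openapi.json"
    spec_path.write_text(json.dumps(spec), encoding="utf-8")
    output_config = load_output_config(spec_path, component="Contact")

print(json.dumps(output_config, indent=2))
```

The sketch doesn’t resolve `$ref` pointers. A reference such as `#/components/schemas/Address` no longer resolves once the component is lifted out of the spec, so inline or relocate it first.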

## Pass the schema in the request

Set `additionalProperties` to `false` on every object, and remove any [unsupported features](https://platform.claude.com/docs/en/build-with-claude/structured-outputs/schema-rules#unsupported-features), because they cause the request to fail with a 400 error. Also remove [keywords that aren’t part of JSON Schema](https://platform.claude.com/docs/en/build-with-claude/structured-outputs/schema-rules#schema-keywords), such as OpenAPI’s `nullable`. Then pass the schema in `output_config.format`:

<Tabs>
  <Tab title="cURL">
    This request sends the access token from your [CLI sign-in](https://platform.claude.com/docs/en/manage-claude/authentication#sign-in-with-the-cli). A workload, such as a CI job, uses a token from [Workload Identity Federation](https://platform.claude.com/docs/en/manage-claude/workload-identity-federation#authenticate-from-your-workload) instead. If you have a Developer API key, [send the key in place of the token](https://platform.claude.com/docs/en/manage-claude/api-keys#run-the-docs-samples-with-a-key).

    ```bash
    curl https://api.anthropic.com/v1/messages \
      -H "content-type: application/json" \
      -H "Authorization: Bearer $(ant auth print-credentials --access-token)" \
      -H "anthropic-version: 2026-10-21" \
      -d '{
        "model": "claude-opus-5-6",
        "max_tokens": 1024,
        "messages": [
          {
            "role": "user",
            "content": "Extract the key information from this email: John Smith (john@example.com) is interested in our Enterprise plan and wants to schedule a demo for next Tuesday at 2pm."
          }
        ],
        "output_config": {
          "format": {
            "type": "json_schema",
            "schema": {
              "type": "object",
              "properties": {
                "name": {"type": "string"},
                "email": {"type": "string"},
                "plan_interest": {"type": "string"},
                "demo_requested": {"type": "boolean"}
              },
              "required": ["name", "email", "plan_interest", "demo_requested"],
              "additionalProperties": false
            }
          }
        }
      }'
    ```

    Claude returns JSON like this in the response’s text content block:

    ```json Output
    {
      "name": "John Smith",
      "email": "john@example.com",
      "plan_interest": "Enterprise",
      "demo_requested": true
    }
    ```
  </Tab>

  <Tab title="CLI">
    ```bash
    ant messages create <<'YAML'
    model: claude-opus-5-6
    max_tokens: 1024
    messages:
      - role: user
        content: >-
          Extract the key information from this email: John Smith
          (john@example.com) is interested in our Enterprise plan and wants
          to schedule a demo for next Tuesday at 2pm.
    output_config:
      format:
        type: json_schema
        schema:
          type: object
          properties:
            name: {type: string}
            email: {type: string}
            plan_interest: {type: string}
            demo_requested: {type: boolean}
          required: [name, email, plan_interest, demo_requested]
          additionalProperties: false
    YAML
    ```

    Claude returns JSON like this in the response’s text content block:

    ```json Output
    {
      "name": "John Smith",
      "email": "john@example.com",
      "plan_interest": "Enterprise",
      "demo_requested": true
    }
    ```
  </Tab>

  <Tab title="Python">
    ```python
    import json

    import anthropic

    client = anthropic.Anthropic()

    response = client.messages.create(
        model="claude-opus-5-6",
        max_tokens=1024,
        messages=[
            {
                "role": "user",
                "content": (
                    "Extract the key information from this email: "
                    "John Smith (john@example.com) is interested in our Enterprise plan "
                    "and wants to schedule a demo for next Tuesday at 2pm."
                ),
            }
        ],
        output_config={
            "format": {
                "type": "json_schema",
                "schema": {
                    "type": "object",
                    "properties": {
                        "name": {"type": "string"},
                        "email": {"type": "string"},
                        "plan_interest": {"type": "string"},
                        "demo_requested": {"type": "boolean"},
                    },
                    "required": ["name", "email", "plan_interest", "demo_requested"],
                    "additionalProperties": False,
                },
            }
        },
    )
    text = next(block.text for block in response.content if block.type == "text")
    contact = json.loads(text)
    print(contact)
    ```

    The previous example outputs:

    ```text Output wrap
    {'name': 'John Smith', 'email': 'john@example.com', 'plan_interest': 'Enterprise', 'demo_requested': True}
    ```

    To move [constraints not supported by the API](https://platform.claude.com/docs/en/build-with-claude/structured-outputs/schema-rules#json-schema-limitations) into field descriptions, pass the schema through `transform_schema()` from the `anthropic` package before sending it, and edit the result if you need to. `transform_schema()` also accepts a Pydantic model. Unlike `client.messages.parse()`, it returns the transformed schema rather than sending it.
  </Tab>

  <Tab title="TypeScript">
    ```typescript
    import Anthropic from "@anthropic-ai/sdk";
    import { jsonSchemaOutputFormat } from "@anthropic-ai/sdk/helpers/json-schema";

    const client = new Anthropic();

    const response = await client.messages.parse({
      model: "claude-opus-5-6",
      max_tokens: 1024,
      messages: [
        {
          role: "user",
          content:
            "Extract the key information from this email: " +
            "John Smith (john@example.com) is interested in our Enterprise plan " +
            "and wants to schedule a demo for next Tuesday at 2pm."
        }
      ],
      output_config: {
        format: jsonSchemaOutputFormat({
          type: "object",
          properties: {
            name: { type: "string" },
            email: { type: "string" },
            plan_interest: { type: "string" },
            demo_requested: { type: "boolean" }
          },
          required: ["name", "email", "plan_interest", "demo_requested"],
          additionalProperties: false
        } as const)
      }
    });

    // response.parsed_output is typed as
    // { name: string; email: string; plan_interest: string; demo_requested: boolean } | null
    console.log(response.parsed_output);
    ```

    Use `jsonSchemaOutputFormat()` to pass a plain JSON schema to `parse()` without installing Zod. The API returns a response that conforms to the schema. If you declare the schema with `as const`, TypeScript infers the type of `parsed_output` from it. For an imported or generated schema, `parsed_output` is typed as `unknown`.

    By default, the helper [transforms the schema](https://platform.claude.com/docs/en/build-with-claude/structured-outputs/sdk-helpers#how-sdk-transformation-works) the same way `zodOutputFormat()` does. Pass `{ transform: false }` as the second argument to send it unchanged. Unlike `zodOutputFormat()`, it doesn’t validate the response, so it doesn’t catch violations of [constraints not supported by the API](https://platform.claude.com/docs/en/build-with-claude/structured-outputs/schema-rules#json-schema-limitations), such as `minimum`.

    The previous example outputs:

    ```text Output wrap
    {
      name: 'John Smith',
      email: 'john@example.com',
      plan_interest: 'Enterprise',
      demo_requested: true
    }
    ```
  </Tab>

  <Tab title="C#">
    ```csharp
    using System;
    using System.Collections.Generic;
    using System.Linq;
    using System.Text.Json;
    using Anthropic;
    using Anthropic.Models.Messages;

    var client = new AnthropicClient();

    var response = await client.Messages.Create(new MessageCreateParams
    {
        Model = Model.ClaudeOpus5_6,
        MaxTokens = 1024,
        Messages = [
            new UserMessageParam
            {
                Content = "Extract the key information from this email: "
                    + "John Smith (john@example.com) is interested in our Enterprise plan "
                    + "and wants to schedule a demo for next Tuesday at 2pm."
            }
        ],
        OutputConfig = new OutputConfig
        {
            Format = new JsonOutputFormat
            {
                Schema = new Dictionary<string, JsonElement>
                {
                    ["type"] = JsonSerializer.SerializeToElement("object"),
                    ["properties"] = JsonSerializer.SerializeToElement(new
                    {
                        name = new { type = "string" },
                        email = new { type = "string" },
                        plan_interest = new { type = "string" },
                        demo_requested = new { type = "boolean" },
                    }),
                    ["required"] = JsonSerializer.SerializeToElement(
                        new[] { "name", "email", "plan_interest", "demo_requested" }),
                    ["additionalProperties"] = JsonSerializer.SerializeToElement(false),
                },
            },
        },
    });

    if (response.Content.Select(block => block.Value).OfType<TextBlock>().FirstOrDefault() is { } textBlock)
    {
        var contact = JsonSerializer.Deserialize<JsonElement>(textBlock.Text);
        Console.WriteLine(contact);
    }
    ```

    The previous example outputs:

    ```json Output
    {"name":"John Smith","email":"john@example.com","plan_interest":"Enterprise","demo_requested":true}
    ```
  </Tab>

  <Tab title="Go">
    ```go
    package main

    import (
    	"context"
    	"encoding/json"
    	"fmt"

    	"github.com/anthropics/anthropic-sdk-go/v2"
    )

    type ContactInfo struct {
    	Name          string `json:"name"`
    	Email         string `json:"email"`
    	PlanInterest  string `json:"plan_interest"`
    	DemoRequested bool   `json:"demo_requested"`
    }

    func main() {
    	client := anthropic.NewClient()

    	message, _ := client.Messages.New(context.TODO(), anthropic.MessageNewParams{
    		Model:     anthropic.ModelClaudeOpus5_6,
    		MaxTokens: 1024,
    		Messages: []anthropic.MessageParam{
    			anthropic.NewUserMessage(anthropic.NewTextBlock(
    				"Extract the key information from this email: " +
    					"John Smith (john@example.com) is interested in our Enterprise plan " +
    					"and wants to schedule a demo for next Tuesday at 2pm.",
    			)),
    		},
    		OutputConfig: anthropic.OutputConfigParam{
    			Format: anthropic.JSONOutputFormatParam{
    				Schema: map[string]any{
    					"type": "object",
    					"properties": map[string]any{
    						"name":           map[string]string{"type": "string"},
    						"email":          map[string]string{"type": "string"},
    						"plan_interest":  map[string]string{"type": "string"},
    						"demo_requested": map[string]string{"type": "boolean"},
    					},
    					"required":             []string{"name", "email", "plan_interest", "demo_requested"},
    					"additionalProperties": false,
    				},
    			},
    		},
    	})

    	for _, block := range message.Content {
    		switch variant := block.AsAny().(type) {
    		case anthropic.TextBlock:
    			var contact ContactInfo
    			json.Unmarshal([]byte(variant.Text), &contact)
    			fmt.Printf("%#v\n", contact)
    		}
    	}
    }
    ```

    The previous example outputs:

    ```text Output wrap
    main.ContactInfo{Name:"John Smith", Email:"john@example.com", PlanInterest:"Enterprise", DemoRequested:true}
    ```

    To have the SDK transform a map schema, pass it through `BetaJSONSchemaOutputFormat()` on the beta API.
  </Tab>

  <Tab title="Java">
    ```java
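    import com.anthropic.client.AnthropicClient;
    import com.anthropic.client.okhttp.AnthropicOkHttpClient;
    import com.anthropic.core.JsonValue;
    import com.anthropic.models.messages.JsonOutputFormat;
    import com.anthropic.models.messages.MessageCreateParams;
    import com.anthropic.models.messages.Model;
    import com.anthropic.models.messages.OutputConfig;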
    import com.fasterxml.jackson.databind.JsonNode;
    import com.fasterxml.jackson.databind.ObjectMapper;

    void main() throws Exception {
        AnthropicClient client = AnthropicOkHttpClient.fromEnv();

        Map<String, Object> properties = new LinkedHashMap<>();
        properties.put("name", Map.of("type", "string"));
        properties.put("email", Map.of("type", "string"));
        properties.put("plan_interest", Map.of("type", "string"));
        properties.put("demo_requested", Map.of("type", "boolean"));

        JsonOutputFormat.Schema schema = JsonOutputFormat.Schema.builder()
            .putAdditionalProperty("type", JsonValue.from("object"))
            .putAdditionalProperty("properties", JsonValue.from(properties))
            .putAdditionalProperty("required", JsonValue.from(
                List.of("name", "email", "plan_interest", "demo_requested")))
            .putAdditionalProperty("additionalProperties", JsonValue.from(false))
            .build();

        OutputConfig outputConfig = OutputConfig.builder()
            .format(JsonOutputFormat.builder()
                .schema(schema)
                .build())
            .build();

        MessageCreateParams createParams = MessageCreateParams.builder()
            .model(Model.CLAUDE_OPUS_5_6)
            .maxTokens(1024)
            .outputConfig(outputConfig)
            .addUserMessage("Extract the key information from this email: "
                + "John Smith (john@example.com) is interested in our Enterprise plan "
                + "and wants to schedule a demo for next Tuesday at 2pm.")
            .build();

        String json = client.messages().create(createParams).content().stream()
            .flatMap(contentBlock -> contentBlock.text().stream())
            .findFirst()
            .orElseThrow()
            .text();

        JsonNode contact = new ObjectMapper().readTree(json);
        IO.println(contact);
    }
    ```

    The previous example outputs:

    ```json Output
    {"name":"John Smith","email":"john@example.com","plan_interest":"Enterprise","demo_requested":true}
    ```

    For a more extensive example that builds a nested schema with arrays and descriptions, see [`StructuredOutputsRawExample.java`](https://github.com/anthropics/anthropic-sdk-java/blob/main/anthropic-java-example/src/main/java/com/anthropic/example/StructuredOutputsRawExample.java) in the SDK repository.
  </Tab>

  <Tab title="PHP">
    ```php
    <?php

    require __DIR__ . '/vendor/autoload.php';

    use Anthropic\Client;
    use Anthropic\Messages\JSONOutputFormat;
    use Anthropic\Messages\OutputConfig;

    $client = new Client();

    $message = $client->messages->create(
        maxTokens: 1024,
        messages: [
            [
                'role' => 'user',
                'content' => 'Extract the key information from this email: '
                    . 'John Smith (john@example.com) is interested in our Enterprise plan '
                    . 'and wants to schedule a demo for next Tuesday at 2pm.',
            ],
        ],
        model: 'claude-opus-5-6',
        outputConfig: OutputConfig::with(format: JSONOutputFormat::with(schema: [
            'type' => 'object',
            'properties' => [
                'name' => ['type' => 'string'],
                'email' => ['type' => 'string'],
                'plan_interest' => ['type' => 'string'],
                'demo_requested' => ['type' => 'boolean'],
            ],
            'required' => ['name', 'email', 'plan_interest', 'demo_requested'],
            'additionalProperties' => false,
        ])),
    );

    // array_find() requires PHP 8.4 or later.
    $textBlock = array_find($message->content, static fn ($block): bool => $block instanceof \Anthropic\Messages\TextBlock)
        ?? throw new \RuntimeException('Expected a text block in the response.');
    $contact = json_decode($textBlock->text, associative: true);
    var_dump($contact);
    ```

    Pass the schema as an associative array to `JSONOutputFormat::with()` inside `OutputConfig::with()`, and decode the response with `json_decode()`.

    The previous example outputs:

    ```text Output wrap
    array(4) {
      ["name"]=>
      string(10) "John Smith"
      ["email"]=>
      string(16) "john@example.com"
      ["plan_interest"]=>
      string(10) "Enterprise"
      ["demo_requested"]=>
      bool(true)
    }
    ```
  </Tab>

  <Tab title="Ruby">
    ```ruby
    require "anthropic"
    require "json"

    client = Anthropic::Client.new

    response = client.messages.create(
      model: Anthropic::Model::CLAUDE_OPUS_5_6,
      max_tokens: 1024,
      messages: [
        {
          role: "user",
          content: "Extract the key information from this email: " \
            "John Smith (john@example.com) is interested in our Enterprise plan " \
            "and wants to schedule a demo for next Tuesday at 2pm."
        }
      ],
      output_config: {
        format: {
          type: "json_schema",
          schema: {
            type: "object",
            properties: {
              name: { type: "string" },
              email: { type: "string" },
              plan_interest: { type: "string" },
              demo_requested: { type: "boolean" }
            },
            required: ["name", "email", "plan_interest", "demo_requested"],
            additionalProperties: false
          }
        }
      }
    )

    # The implicit block parameter `it` requires Ruby 3.4 or later.
    text = response.content.find { it.type == :text }.text
    contact = JSON.parse(text)
    p contact
    ```

    The previous example outputs:

    ```text Output wrap
    {"name" => "John Smith", "email" => "john@example.com", "plan_interest" => "Enterprise", "demo_requested" => true}
    ```
  </Tab>

  <Tab title="Rust">
    ```rust
    use anthropic::{
        Client,
        types::messages::{JsonOutputFormat, MessageCreateParams, MessageParam, Model, OutputConfig},
    };
    use serde_json::{Value, json};

    #[tokio::main]
    async fn main() -> anthropic::Result<()> {
        let client = Client::from_env()?;

        let format = JsonOutputFormat::new(json!({
            "type": "object",
            "properties": {
                "name": { "type": "string" },
                "email": { "type": "string" },
                "plan_interest": { "type": "string" },
                "demo_requested": { "type": "boolean" },
            },
            "required": ["name", "email", "plan_interest", "demo_requested"],
            "additionalProperties": false,
        }));

        let prompt = "Extract the key information from this email: \
            John Smith (john@example.com) is interested in our Enterprise plan \
            and wants to schedule a demo for next Tuesday at 2pm.";
        let question = MessageParam::user(prompt);
        let params = MessageCreateParams::builder()
            .model(Model::ClaudeOpus5_6)
            .max_tokens(1024)
            .messages([question])
            .output_config(OutputConfig::new().format(format))
            .build();
        let response = client.messages().create(params).await?;

        let contact: Value = response.parse_output()?;
        println!("{contact:#}");
        Ok(())
    }
    ```

    The previous example outputs:

    ```json Output
    {
      "name": "John Smith",
      "email": "john@example.com",
      "plan_interest": "Enterprise",
      "demo_requested": true
    }
    ```

    To move [constraints not supported by the API](https://platform.claude.com/docs/en/build-with-claude/structured-outputs/schema-rules#json-schema-limitations) into field descriptions, pass the schema through `anthropic::json_schema::transform()` before sending it.
  </Tab>
</Tabs>
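
The cleanup steps (closing every object and removing keywords that aren’t part of JSON Schema) can be sketched in plain Python. The `prepare_schema` helper is hypothetical. Only `nullable` comes from this page, so treat the rest of the keyword list, and the rewrite of `nullable` as an `anyOf` with `null`, as assumptions to check against the schema rules.

```python
import json

# Assumed list of OpenAPI-only keywords; check it against the schema rules.
OPENAPI_ONLY = {"nullable", "discriminator", "xml", "externalDocs", "example"}


def prepare_schema(schema):
    """Hypothetical helper: return a cleaned copy of an OpenAPI-style schema."""
    if not isinstance(schema, dict):
        return schema  # Leave non-dict values, such as boolean schemas, unchanged.

    result = {key: value for key, value in schema.items() if key not in OPENAPI_ONLY}

    # These keywords map names to subschemas, so clean the values and keep the names.
    for key in ("properties", "$defs", "definitions"):
        if key in result:
            result[key] = {name: prepare_schema(sub) for name, sub in result[key].items()}
    if "anyOf" in result:
        result["anyOf"] = [prepare_schema(sub) for sub in result["anyOf"]]
    if "items" in result:
        result["items"] = prepare_schema(result["items"])

    if result.get("type") == "object":
        result["additionalProperties"] = False
    # Assumption: anyOf with a null branch is an accepted replacement for nullable.
    if schema.get("nullable") is True:
        return {"anyOf": [result, {"type": "null"}]}
    return result


# Hypothetical input with a nested object and a nullable field.
openapi_schema = {
    "type": "object",
    "properties": {
        "company": {"type": "object", "properties": {"name": {"type": "string"}}},
        "phone": {"type": "string", "nullable": True},
    },
}

prepared = prepare_schema(openapi_schema)
print(json.dumps(prepared, indent=2))
```

The helper walks only the positions that hold subschemas, so a property that happens to be named `nullable` survives. It doesn’t descend into `allOf` or `oneOf`, and it doesn’t remove unsupported features.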
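
Once a constraint such as `minimum` moves into a field description, it guides Claude but isn’t enforced, so you may want to check it yourself. The following is a minimal sketch of that pattern, not the SDK’s transformation. Both helpers, the description wording, and the `seats` field are hypothetical. It assumes `maximum` needs the same handling as `minimum`, and it covers top-level properties only.

```python
import json

# Assumption: maximum is handled like minimum.
BOUNDS = ("minimum", "maximum")


def move_bounds_to_descriptions(schema):
    """Hypothetical helper: copy the schema with numeric bounds written as text."""
    properties = {}
    for name, field in schema["properties"].items():
        kept = {key: value for key, value in field.items() if key not in BOUNDS}
        notes = ", ".join(f"{key}: {field[key]}" for key in BOUNDS if key in field)
        if notes:
            kept["description"] = f"{field.get('description', '')} ({notes})".strip()
        properties[name] = kept
    return {**schema, "properties": properties}


def find_violations(schema, data):
    """Hypothetical helper: compare parsed output with the original bounds."""
    violations = []
    for name, field in schema["properties"].items():
        if name not in data:
            continue
        if "minimum" in field and data[name] < field["minimum"]:
            violations.append(f"{name} is below {field['minimum']}")
        if "maximum" in field and data[name] > field["maximum"]:
            violations.append(f"{name} is above {field['maximum']}")
    return violations


original = {
    "type": "object",
    "properties": {
        "seats": {
            "type": "integer",
            "description": "Number of seats",
            "minimum": 1,
            "maximum": 500,
        }
    },
    "required": ["seats"],
    "additionalProperties": False,
}

to_send = move_bounds_to_descriptions(original)
reply = json.loads('{"seats": 0}')  # Stand-in for the response's text content block.

print(to_send["properties"]["seats"]["description"])  # Number of seats (minimum: 1, maximum: 500)
print(find_violations(original, reply))  # ['seats is below 1']
```

Keep the original schema after you transform it, because the copy you send no longer has the bounds that the check needs.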

## Next steps

<CardGroup cols={2}>
  <Card title="Structured outputs schema rules" icon="check" href="https://platform.claude.com/docs/en/build-with-claude/structured-outputs/schema-rules">
    Supported JSON Schema features, property order, complexity limits, and schema compilation.
  </Card>

  <Card title="Structured outputs SDK helpers" icon="terminal" href="https://platform.claude.com/docs/en/build-with-claude/structured-outputs/sdk-helpers">
    How the SDKs transform schemas, and the Java, PHP, and Ruby options.
  </Card>
</CardGroup>
