---
title: Structured outputs on Claude 5.5 and earlier
url: https://platform.claude.com/docs/en/build-with-claude/structured-outputs/earlier-models
description: How responses, schema rules, complexity limits, and schema caching differ for structured outputs on Claude 5.5 and earlier models.
featureMetadata:
  status: stable
  zdr:
    eligibility: qualified
    note: "Restrictions apply to [Covered Models](https://platform.claude.com/docs/en/manage-claude/api-and-data-retention#model-specific-data-retention-requirements). Your prompts and Claude's outputs are not stored. Only the JSON schema is cached, for up to 24 hours since last use. This also covers strict tool use (`strict: true` on tools), which uses the same grammar pipeline."
  supportedModels:
    - claude-fable-5-2
    - claude-mythos-5-2
    - claude-fable-5-1
    - claude-mythos-5-1
    - claude-fable-5
    - claude-mythos-5
    - claude-mythos-preview
    - claude-opus-5-6
    - claude-opus-5-5
    - claude-opus-5
    - claude-sonnet-5-6
    - claude-sonnet-5-5
    - claude-sonnet-5
    - claude-haiku-5-5
    - claude-haiku-4-5-20251001
    - claude-opus-4-8
    - claude-opus-4-7
    - claude-opus-4-6
    - claude-sonnet-4-6
    - claude-opus-4-5-20251101
  supportedPlatforms:
    Claude API: stable
    Amazon Bedrock: stable
    Amazon Bedrock (bedrock-runtime): stable
    Claude Platform on AWS: stable
    Claude Models on Google Cloud (Anthropic managed): stable
    Claude Models on Google Cloud (Google managed): stable
    Microsoft Foundry: stable
---

This page covers Claude Mythos Preview and every model with a version number of 5.5 or lower, such as Claude Haiku 5.5 and Claude Fable 5.2.

## Responses

Responses from these models differ from those of later models in these ways:

* **Stop reason:** These models don’t return `schema_enforcement_failed`.
* **Enum values:** The capitalization of a value can differ from your schema. See [Enum value capitalization](https://platform.claude.com/docs/en/build-with-claude/structured-outputs/earlier-models#enum-value-casing).
* **Optional properties:** Claude can [skip an optional property](https://platform.claude.com/docs/en/build-with-claude/structured-outputs/earlier-models#property-ordering) that your schema lists before a required one, even when your input has a value for it.
* **Streaming:** Structured outputs stream in smaller pieces than on later models.

### Enum value capitalization

Compare enum values case-insensitively, and avoid enum values that differ only in capitalization.

Structured outputs don’t guarantee the capitalization of string `enum` and `const` values. Claude might return a value that differs from your schema only in capitalization, typically in the first letter of a word following a space. For example, given this schema:

```json
{
  "type": "string",
  "enum": ["Conversation Topic 1", "Conversation Topic 2", "Conversation topic 3"]
}
```

The output might contain `"Conversation Topic 3"` (capital “T”) even though that exact value isn’t in the enum. The response completes normally, with no error and no special `stop_reason`. This applies to both JSON outputs and strict tool use.
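
The following minimal sketch shows one way to compare values case-insensitively and map them back to the spelling in your schema. The helper `canonical_enum_value` is hypothetical and isn’t part of any SDK.

```python
# Hypothetical helper for illustration, not an SDK function.
def canonical_enum_value(value: str, allowed: list[str]) -> str:
    """Return the schema's spelling of `value`, ignoring capitalization."""
    by_folded = {item.casefold(): item for item in allowed}
    # A collision means two enum values can't be told apart case-insensitively.
    if len(by_folded) != len(allowed):
        raise ValueError("enum values repeat or differ only in capitalization")
    try:
        return by_folded[value.casefold()]
    except KeyError:
        raise ValueError(f"{value!r} is not in the enum") from None


topics = ["Conversation Topic 1", "Conversation Topic 2", "Conversation topic 3"]
print(canonical_enum_value("Conversation Topic 3", topics))  # Conversation topic 3
```

The collision check rejects enums whose values differ only in capitalization, because a case-insensitive comparison can’t choose between them.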

### Property ordering

Claude writes properties in the order that your schema lists them, whether they’re required or optional. It can skip an optional property, and it can’t go back to that property after it writes a later one.

In this schema, the optional `notes` comes before the required properties:

```json
{
  "type": "object",
  "properties": {
    "notes": { "type": "string" },
    "name": { "type": "string" },
    "email": { "type": "string" },
    "age": { "type": "integer" }
  },
  "required": ["name", "email"],
  "additionalProperties": false
}
```

If Claude starts with `name`, the output can’t include `notes`, even when your input has a value for it. The request still succeeds:

```json
{
  "name": "John Smith",
  "email": "john@example.com",
  "age": 35
}
```

To avoid losing a value, mark all properties as required, and allow `null` for any value that your input might lack. Each property that allows `null` counts toward the [limit on union types](https://platform.claude.com/docs/en/build-with-claude/structured-outputs/earlier-models#complexity-limits). If you keep optional properties, list them after the required ones.
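
The following minimal sketch applies both options to the schema above. The helpers `require_all` and `required_first` are hypothetical, and they assume a flat object schema in which each property has a single `type` string and no `enum`.

```python
import copy


# Hypothetical helpers. Assumption: a flat schema with one `type` string per property.
def require_all(schema: dict) -> dict:
    """Make every property required, and allow null where it was optional."""
    result = copy.deepcopy(schema)
    required = set(result.get("required", []))
    for name, prop in result["properties"].items():
        if name not in required:
            prop["type"] = [prop["type"], "null"]
    result["required"] = list(result["properties"])
    return result


def required_first(schema: dict) -> dict:
    """Keep optional properties, but list them after the required ones."""
    result = copy.deepcopy(schema)
    required = set(result.get("required", []))
    # sorted() is stable, so each group keeps its original order.
    names = sorted(result["properties"], key=lambda name: name not in required)
    result["properties"] = {name: result["properties"][name] for name in names}
    return result


schema = {
    "type": "object",
    "properties": {
        "notes": {"type": "string"},
        "name": {"type": "string"},
        "email": {"type": "string"},
        "age": {"type": "integer"},
    },
    "required": ["name", "email"],
    "additionalProperties": False,
}

print(require_all(schema)["properties"]["notes"])  # {'type': ['string', 'null']}
print(list(required_first(schema)["properties"]))  # ['name', 'email', 'notes', 'age']
```

For this schema, `require_all` adds two union types (`notes` and `age`), and `required_first` keeps two optional parameters.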

## Schema rules

The [JSON Schema limitations](https://platform.claude.com/docs/en/build-with-claude/structured-outputs/schema-rules#json-schema-limitations) apply, with these differences:

* **Nonstandard keywords:** These models accept most [keywords that aren’t part of JSON Schema](https://platform.claude.com/docs/en/build-with-claude/structured-outputs/schema-rules#schema-keywords), such as OpenAPI’s `nullable`. Don’t rely on them, because later models return an error.
* **Enum values:** The output can differ from an `enum` or `const` value in [capitalization](https://platform.claude.com/docs/en/build-with-claude/structured-outputs/earlier-models#enum-value-casing).
* **References to the root schema:** The API accepts `"$ref": "#"` outside `$defs` and `definitions`, but Claude can’t nest a value there. The output has an empty or invalid value, with no error.
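
Because these models accept both patterns without an error, a check before you send the request can catch them. The following minimal sketch flags `nullable` and `"$ref": "#"` outside `$defs` and `definitions`. The helper `find_problems` and the example schema are hypothetical, and the check covers only these two cases.

```python
# Hypothetical helper that checks only two of the differences listed above.
def find_problems(node, path: str = "#", in_defs: bool = False) -> list[str]:
    """Walk a schema and report `nullable` and root references outside definitions."""
    problems = []
    if isinstance(node, list):
        for index, item in enumerate(node):
            problems += find_problems(item, f"{path}/{index}", in_defs)
    elif isinstance(node, dict):
        # The keyword has a boolean value; a property named "nullable" normally has an object.
        if isinstance(node.get("nullable"), bool):
            problems.append(f"{path}: nonstandard keyword nullable")
        if node.get("$ref") == "#" and not in_defs:
            problems.append(f"{path}: reference to the root schema")
        for key, value in node.items():
            # Assumption: no property is itself named "$defs" or "definitions".
            inside = in_defs or key in ("$defs", "definitions")
            problems += find_problems(value, f"{path}/{key}", inside)
    return problems


# Hypothetical schema that contains both patterns.
schema = {
    "type": "object",
    "properties": {
        "nickname": {"type": "string", "nullable": True},
        "children": {"type": "array", "items": {"$ref": "#"}},
    },
    "required": ["nickname", "children"],
    "additionalProperties": False,
}

for problem in find_problems(schema):
    print(problem)
# #/properties/nickname: nonstandard keyword nullable
# #/properties/children/items: reference to the root schema
```

The JSON Schema equivalent of `nullable` on a string is `"type": ["string", "null"]`.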

### Complexity limits

These limits apply along with the [additional internal limits](https://platform.claude.com/docs/en/build-with-claude/structured-outputs/schema-rules#additional-internal-limits):

| Limit | Value | Description |
| ----- | ----- | ----- |
| Strict tools per request | 20 | Maximum number of tools with `strict: true`. Non-strict tools don’t count toward this limit. |
| Optional parameters | 24 | Total optional parameters across all strict tool schemas and JSON output schemas. Each parameter not listed in `required` counts toward this limit. |
| Parameters with union types | 16 | Total parameters that use `anyOf` or type arrays (for example, `"type": ["string", "null"]`) across all strict schemas. Union types are especially expensive because they make compilation cost grow exponentially. |

These limits apply to the combined total across all strict schemas in a single request. For example, four strict tools that each have six optional parameters reach the 24-parameter limit together (4 × 6 = 24), even though no single tool seems complex.
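
The following minimal sketch estimates these totals before you send a request, using the four-tool example. The helpers `count_parameters` and `request_totals` are hypothetical. They count only top-level properties, and they don’t follow `$ref`, so the API’s count might differ.

```python
LIMITS = {"strict_tools": 20, "optional": 24, "union": 16}


# Hypothetical helpers. They count only top-level properties.
def count_parameters(schema: dict) -> tuple[int, int]:
    """Return (optional, union) parameter counts. Doesn't follow $ref."""
    optional = union = 0
    required = set(schema.get("required", []))
    for name, prop in schema.get("properties", {}).items():
        if name not in required:
            optional += 1
        if "anyOf" in prop or isinstance(prop.get("type"), list):
            union += 1
    return optional, union


def request_totals(strict_tool_schemas: list, output_schema=None) -> dict:
    """Sum the counts across every strict schema in one request."""
    schemas = list(strict_tool_schemas)
    if output_schema is not None:
        schemas.append(output_schema)
    counts = [count_parameters(schema) for schema in schemas]
    return {
        "strict_tools": len(strict_tool_schemas),
        "optional": sum(optional for optional, _ in counts),
        "union": sum(union for _, union in counts),
    }


# Hypothetical tool schema with six optional parameters.
tool = {
    "type": "object",
    "properties": {f"option_{i}": {"type": "string"} for i in range(6)},
    "additionalProperties": False,
}

totals = request_totals([tool] * 4)
for name, limit in LIMITS.items():
    print(f"{name}: {totals[name]} of {limit}")
# strict_tools: 4 of 20
# optional: 24 of 24
# union: 0 of 16
```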

If a request reaches the limit on optional parameters or returns `Schema is too complex for compilation.`, make parameters `required` where possible. Each optional parameter roughly doubles a portion of the grammar’s state space. If a parameter always has a reasonable default, consider making it required and having Claude provide that default explicitly. For other ways to simplify a schema, see [The schema is too complex](https://platform.claude.com/docs/en/build-with-claude/structured-outputs/troubleshooting#tips-for-reducing-schema-complexity).
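
The following minimal sketch shows one way to make parameters required and state their defaults, assuming that you tell Claude the default through the `description` field. The helper `require_with_defaults`, the search schema, and the default values are hypothetical.

```python
import copy
import json


# Hypothetical helper. Assumption: the default is communicated in `description`.
def require_with_defaults(schema: dict, defaults: dict) -> dict:
    """Make each parameter in `defaults` required and describe its default."""
    result = copy.deepcopy(schema)
    required = result.setdefault("required", [])
    for name, default in defaults.items():
        prop = result["properties"][name]
        hint = f"Use {json.dumps(default)} if the input doesn't specify a value."
        prop["description"] = f"{prop.get('description', '')} {hint}".strip()
        if name not in required:
            required.append(name)
    return result


# Hypothetical tool schema with two optional parameters.
search_schema = {
    "type": "object",
    "properties": {
        "query": {"type": "string"},
        "limit": {"type": "integer", "description": "Maximum number of results."},
        "sort": {"type": "string", "enum": ["relevance", "date"]},
    },
    "required": ["query"],
    "additionalProperties": False,
}

simpler = require_with_defaults(search_schema, {"limit": 10, "sort": "relevance"})
print(simpler["required"])  # ['query', 'limit', 'sort']
print(simpler["properties"]["limit"]["description"])
# Maximum number of results. Use 10 if the input doesn't specify a value.
```

Unlike allowing `null`, this approach removes optional parameters without adding union types.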

## Grammar compilation and caching

The API compiles each schema into a grammar and caches it:

* **First request latency:** The first request that uses a schema takes longer because the grammar has to compile.
* **Automatic caching:** Compiled grammars stay cached for 24 hours from last use, which makes later requests with the same schema much faster.
* **Cache invalidation:** Changing the structure of the JSON schema invalidates the grammar cache. When a request uses both structured outputs and tool use, changing its set of tools also invalidates the cache. Changing only `description` fields doesn’t.
* **Grammar state:** Grammar state resets between sections, so the schema doesn’t constrain [thinking](https://platform.claude.com/docs/en/build-with-claude/thinking).
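
The cache invalidation rule can be approximated on the client to predict which changes might trigger a new compilation. The following minimal sketch hashes the schema and tools after removing `description` fields. The helpers `strip_descriptions` and `grammar_fingerprint` and the example tool are hypothetical, and the hash isn’t the API’s cache key.

```python
import hashlib
import json


# Hypothetical helpers. The fingerprint is a local estimate, not the API's cache key.
def strip_descriptions(node):
    """Remove `description` text, but keep properties named "description"."""
    if isinstance(node, list):
        return [strip_descriptions(item) for item in node]
    if isinstance(node, dict):
        return {
            key: strip_descriptions(value)
            for key, value in node.items()
            if not (key == "description" and isinstance(value, str))
        }
    return node


def grammar_fingerprint(schema: dict, tools=()) -> str:
    """Hash the schema structure and the tools, ignoring descriptions."""
    payload = strip_descriptions({"schema": schema, "tools": list(tools)})
    # Keys aren't sorted, because property order affects the output.
    return hashlib.sha256(json.dumps(payload).encode("utf-8")).hexdigest()


base = {"type": "object", "properties": {"name": {"type": "string"}}}
described = {
    "type": "object",
    "properties": {"name": {"type": "string", "description": "Full name"}},
}
retyped = {"type": "object", "properties": {"name": {"type": "integer"}}}
tool = {"name": "lookup", "input_schema": {"type": "object"}}  # Hypothetical tool

print(grammar_fingerprint(base) == grammar_fingerprint(described))  # True
print(grammar_fingerprint(base) == grammar_fingerprint(retyped))  # False
print(grammar_fingerprint(base) == grammar_fingerprint(base, [tool]))  # False
```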

## Aliases and fallbacks

A request with a schema moves from one of these models to a later one only if you name the later model in `model` or in a `fallbacks` entry (see [Server-side fallback](https://platform.claude.com/docs/en/build-with-claude/refusals-and-fallback/server-side-fallback)). A model alias or `fallbacks: "default"` doesn’t move it.
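
The following minimal sketch expresses this rule as a check. The helper `names_later_model` is hypothetical. It takes the request’s `model` and the model IDs that its `fallbacks` entries name.

```python
# IDs for models later than 5.5.
LATER_MODEL_IDS = {"claude-opus-5-6", "claude-sonnet-5-6"}


# Hypothetical helper. Pass the model IDs that the request's fallbacks entries name.
def names_later_model(model: str, fallback_model_ids=()) -> bool:
    """Return True if the request explicitly names a later model."""
    named = [model, *fallback_model_ids]
    return any(name in LATER_MODEL_IDS for name in named)


# The string "default" names no model, so there are no fallback IDs to pass.
print(names_later_model("claude-opus-5-5"))  # False
print(names_later_model("claude-opus-5-5", ["claude-opus-5-6"]))  # True
```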

## Sections for later models only

These pages and sections describe only models later than Claude 5.5:

* [Streaming structured outputs](https://platform.claude.com/docs/en/build-with-claude/structured-outputs#streaming-structured-outputs), and the note on citations with web search in [Structured outputs](https://platform.claude.com/docs/en/build-with-claude/structured-outputs#feature-compatibility)
* [A strict tool call is missing or cut off](https://platform.claude.com/docs/en/build-with-claude/structured-outputs/troubleshooting#a-strict-tool-call-is-missing-or-cut-off) in Troubleshooting structured outputs, except the advice to run tools only at `tool_use`
* The notes in [The JSON is cut off](https://platform.claude.com/docs/en/build-with-claude/structured-outputs/troubleshooting#the-json-is-cut-off) on leaving room for twice the output, on output that the response doesn’t return, and on stopping before the limit
* [When a call doesn’t match](https://platform.claude.com/docs/en/agents-and-tools/tool-use/strict-tool-use#when-a-call-does-not-match) and [Streaming strict tool calls](https://platform.claude.com/docs/en/agents-and-tools/tool-use/strict-tool-use#streaming-strict-tool-calls) in Strict tool use. The warning there about when to run tool calls applies to all models.
* The notes on strict tool inputs in [Streaming messages](https://platform.claude.com/docs/en/build-with-claude/streaming#input-json-delta) and [Fine-grained tool streaming](https://platform.claude.com/docs/en/agents-and-tools/tool-use/fine-grained-tool-streaming)
* The order of properties in [Property ordering](https://platform.claude.com/docs/en/build-with-claude/structured-outputs/schema-rules#property-ordering) and the [Schema compilation](https://platform.claude.com/docs/en/build-with-claude/structured-outputs/schema-rules#schema-compilation) section, both in Structured outputs schema rules, except the 429 error, which applies to all models

## Next steps

<CardGroup cols={2}>
  <Card title="Structured outputs" icon="book" href="https://platform.claude.com/docs/en/build-with-claude/structured-outputs">
    What structured outputs are, when to use them, and a first request.
  </Card>

  <Card title="Migration guides" icon="list" href="https://platform.claude.com/docs/en/about-claude/models/migration-guide">
    Move to another Claude model.
  </Card>
</CardGroup>