---
title: Structured outputs schema rules
url: https://platform.claude.com/docs/en/build-with-claude/structured-outputs/schema-rules
description: The JSON Schema features that structured outputs support, property order, complexity limits, and schema compilation.
featureMetadata:
  status: stable
  zdr:
    eligibility: qualified
    note: "Restrictions apply to [Covered Models](https://platform.claude.com/docs/en/manage-claude/api-and-data-retention#model-specific-data-retention-requirements). Your prompts and Claude's outputs are not stored. Only the JSON schema is cached, for up to 24 hours since last use. This also covers strict tool use (`strict: true` on tools), which uses the same grammar pipeline."
  supportedModels:
    - claude-fable-5-2
    - claude-mythos-5-2
    - claude-fable-5-1
    - claude-mythos-5-1
    - claude-fable-5
    - claude-mythos-5
    - claude-mythos-preview
    - claude-opus-5-6
    - claude-opus-5-5
    - claude-opus-5
    - claude-sonnet-5-6
    - claude-sonnet-5-5
    - claude-sonnet-5
    - claude-haiku-5-5
    - claude-haiku-4-5-20251001
    - claude-opus-4-8
    - claude-opus-4-7
    - claude-opus-4-6
    - claude-sonnet-4-6
    - claude-opus-4-5-20251101
  supportedPlatforms:
    Claude API: stable
    Amazon Bedrock: stable
    Amazon Bedrock (bedrock-runtime): stable
    Claude Platform on AWS: stable
    Claude Models on Google Cloud (Anthropic managed): stable
    Claude Models on Google Cloud (Google managed): stable
    Microsoft Foundry: stable
---

Some rules and limits differ on Claude 5.5 and earlier models. See [Structured outputs on Claude 5.5 and earlier](https://platform.claude.com/docs/en/build-with-claude/structured-outputs/earlier-models).

## JSON Schema limitations

Structured outputs support standard JSON Schema with some limitations. JSON outputs and [strict tool use](https://platform.claude.com/docs/en/agents-and-tools/tool-use/strict-tool-use) share these limitations.

### Supported features

You can use these features in a schema:

* All basic types: object, array, string, integer, number, boolean, null
* `enum` and `const` (strings, numbers, booleans, or nulls only), which the output matches exactly
* `anyOf` and `allOf`, except the uses listed under [Unsupported features](https://platform.claude.com/docs/en/build-with-claude/structured-outputs/schema-rules#unsupported-features)
* `$ref`, `$defs`, and `definitions`
* `default` property for all supported types
* `required` and `additionalProperties` (`additionalProperties` must be set to `false` for objects)
* String formats: `date-time`, `time`, `date`, `duration`, `email`, `hostname`, `uri`, `ipv4`, `ipv6`, `uuid`
* `pattern`, with the features listed under [Regex patterns](https://platform.claude.com/docs/en/build-with-claude/structured-outputs/schema-rules#regex-patterns)
* Array `minItems` (only values 0 and 1 supported)
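
The following minimal sketch combines several of these features in one schema, written as a Python dictionary. The support ticket and all of its field names are hypothetical.

```python
import json

# Hypothetical schema: the ticket and person fields are illustrative only.
TICKET_SCHEMA = {
    "type": "object",
    "properties": {
        "id": {"type": "string", "format": "uuid"},
        "priority": {"type": "string", "enum": ["low", "high"]},
        "reporter": {"$ref": "#/$defs/person"},
        # 0 and 1 are the only supported minItems values.
        "tags": {"type": "array", "items": {"type": "string"}, "minItems": 1},
    },
    "required": ["id", "priority", "reporter", "tags"],
    "additionalProperties": False,
    "$defs": {
        # Nested objects also set additionalProperties to false.
        "person": {
            "type": "object",
            "properties": {"email": {"type": "string", "format": "email"}},
            "required": ["email"],
            "additionalProperties": False,
        }
    },
}

# json.dumps serializes Python's False as JSON's false.
schema_json = json.dumps(TICKET_SCHEMA)
```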

### Unsupported features

These features return a 400 error that describes the problem:

* Recursive schemas that use `$defs` or `definitions`
* `oneOf` (use `anyOf` instead)
* `not`
* `anyOf` in the same schema object as keywords such as `type` or `properties` (annotations such as `title` and `description` are fine)
* `allOf` with schemas that conflict (for example, different `type` values)
* `allOf` with two or more schemas when one of them directly contains `$ref`, `anyOf`, or `allOf`
* Complex types within enums
* External `$ref` (for example, `"$ref": "http://..."`)
* Numerical constraints (such as `minimum`, `maximum`, `multipleOf`)
* Array constraints beyond `minItems` of 0 or 1
* `additionalProperties` set to anything other than `false` (see [Objects with arbitrary keys](https://platform.claude.com/docs/en/build-with-claude/structured-outputs/schema-rules#objects-with-arbitrary-keys))

Most [keywords that aren’t part of JSON Schema](https://platform.claude.com/docs/en/build-with-claude/structured-outputs/schema-rules#schema-keywords) also return a 400 error.
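
The `oneOf` and `anyOf` rules in the list above often apply together: renaming `oneOf` to `anyOf` isn’t enough if `type` sits in the same schema object. This sketch shows one way to rewrite the schema of a property, assuming a hypothetical payment method with two variants.

```python
# Hypothetical variants: all field names are illustrative only.
CARD = {
    "type": "object",
    "properties": {
        "kind": {"type": "string", "const": "card"},
        "last4": {"type": "string"},
    },
    "required": ["kind", "last4"],
    "additionalProperties": False,
}
BANK = {
    "type": "object",
    "properties": {
        "kind": {"type": "string", "const": "bank"},
        "iban": {"type": "string"},
    },
    "required": ["kind", "iban"],
    "additionalProperties": False,
}

# Unsupported: uses oneOf.
WITH_ONE_OF = {"type": "object", "oneOf": [CARD, BANK]}

# Still unsupported: anyOf shares a schema object with "type".
WITH_SIBLING_TYPE = {"type": "object", "anyOf": [CARD, BANK]}

# Follows both rules: each branch has its own "type", and only an
# annotation sits next to anyOf.
PAYMENT_METHOD = {"description": "How the order was paid.", "anyOf": [CARD, BANK]}
```

`anyOf` requires at least one branch to match, while `oneOf` requires exactly one. The different `const` values for `kind` make these branches mutually exclusive, so the two keywords accept the same values here.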

The API accepts `minLength` and `maxLength` but doesn’t enforce them, so check string lengths in your own code.
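
A minimal sketch of that check follows. The `length_errors` helper and the `title` field are hypothetical, and the sketch assumes you only need to check top-level string properties of an already parsed response.

```python
def length_errors(data: dict, schema: dict) -> list:
    """Hypothetical helper: report top-level strings that break a length rule."""
    errors = []
    for name, rules in schema["properties"].items():
        value = data.get(name)
        if not isinstance(value, str):
            continue  # Length keywords apply only to strings.
        if "minLength" in rules and len(value) < rules["minLength"]:
            errors.append(f"{name}: shorter than {rules['minLength']}")
        if "maxLength" in rules and len(value) > rules["maxLength"]:
            errors.append(f"{name}: longer than {rules['maxLength']}")
    return errors


# Hypothetical schema with length rules that the API doesn't enforce.
TITLE_SCHEMA = {
    "type": "object",
    "properties": {"title": {"type": "string", "minLength": 3, "maxLength": 10}},
    "required": ["title"],
    "additionalProperties": False,
}

problems = length_errors({"title": "A very long title"}, TITLE_SCHEMA)
```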

The API also accepts a reference to the root schema (`"$ref": "#"`) outside `$defs` and `definitions`, but recursive schemas still aren’t supported, so don’t rely on it. To return a tree, use a flat array in which each item names its parent.
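
One way to apply this pattern is sketched here: a flat schema, plus code that rebuilds the tree afterward. The `id`, `parent_id`, and `label` fields and the `build_tree` helper are hypothetical.

```python
# Hypothetical flat schema: root items have a null parent_id.
NODES_SCHEMA = {
    "type": "array",
    "items": {
        "type": "object",
        "properties": {
            "id": {"type": "string"},
            "parent_id": {"type": ["string", "null"]},
            "label": {"type": "string"},
        },
        "required": ["id", "parent_id", "label"],
        "additionalProperties": False,
    },
}


def build_tree(nodes: list) -> list:
    """Hypothetical helper: nest flat items under their parents and return the roots."""
    by_id = {node["id"]: {**node, "children": []} for node in nodes}
    roots = []
    for node in by_id.values():
        parent_id = node["parent_id"]
        if parent_id is None:
            roots.append(node)
        elif parent_id in by_id:
            by_id[parent_id]["children"].append(node)
        else:
            raise ValueError(f"unknown parent: {parent_id}")
    return roots


tree = build_tree([
    {"id": "1", "parent_id": None, "label": "Docs"},
    {"id": "2", "parent_id": "1", "label": "Guides"},
])
```

The schema can’t guarantee that each `parent_id` names an existing item, so the helper checks that itself. It doesn’t detect duplicate IDs or cycles.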

Most SDK helpers can [transform a schema](https://platform.claude.com/docs/en/build-with-claude/structured-outputs/sdk-helpers#how-sdk-transformation-works) that uses unsupported constraints.

### Nonstandard keywords

Most keywords that aren’t part of JSON Schema return a 400 error that names the keyword:

* **Examples:** OpenAPI’s `nullable` and a custom `x-order`.
* **Sources:** Pydantic’s `json_schema_extra`, Zod’s `.meta()`, ArkType’s `.configure()`, or an MCP server’s schema that you send as a strict tool. The Python and TypeScript helpers for JSON outputs move these keywords into `description`. Strict tools and raw schemas keep them, so remove them there.
* **Instead of `nullable`:** Use a type list with `null`, such as `"type": ["string", "null"]`. If the schema has `enum`, `const`, or `allOf`, make that schema one branch of an `anyOf` and make `{"type": "null"}` the other branch.
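
The `nullable` rewrite can be sketched as follows. The `replace_nullable` helper is hypothetical. It handles one schema object at a time and assumes that the object has either a single `type` string or one of `enum`, `const`, and `allOf`.

```python
def replace_nullable(schema: dict) -> dict:
    """Hypothetical helper: rewrite OpenAPI's nullable for one schema object."""
    result = {key: value for key, value in schema.items() if key != "nullable"}
    if not schema.get("nullable"):
        return result
    if any(key in result for key in ("enum", "const", "allOf")):
        # A type list isn't enough here: these keywords could still reject null.
        return {"anyOf": [result, {"type": "null"}]}
    # Assumption: "type" is present and is a single string.
    result["type"] = [result["type"], "null"]
    return result


plain = replace_nullable({"type": "string", "nullable": True})
choice = replace_nullable({"type": "string", "enum": ["a", "b"], "nullable": True})
```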

The following keywords return a 400 error only on an object or next to `anyOf` or `$ref`. Elsewhere, the API accepts them but doesn’t enforce them:

* `example`
* Pydantic’s `ge`, `gt`, `le`, and `lt`
* Pydantic’s `multiple_of`, `max_digits`, and `decimal_places`
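
For strict tools and raw schemas, you might remove such keywords before you send the request. This sketch uses a hypothetical `strip_keywords` helper. It assumes that your custom keywords start with `x-` and that subschemas appear only under the keywords it visits.

```python
UNENFORCED = {
    "example", "ge", "gt", "le", "lt",
    "multiple_of", "max_digits", "decimal_places",
}


def strip_keywords(schema: dict) -> dict:
    """Hypothetical helper: return a copy without the listed and x- keywords."""
    cleaned = {}
    for key, value in schema.items():
        if key in UNENFORCED or key.startswith("x-"):  # Assumption: x- prefix.
            continue
        if key in ("properties", "$defs", "definitions"):
            # These keys are names, not keywords, so a property called
            # "example" is kept and only its subschema is cleaned.
            cleaned[key] = {name: strip_keywords(sub) for name, sub in value.items()}
        elif key in ("anyOf", "allOf"):
            cleaned[key] = [strip_keywords(sub) for sub in value]
        elif key == "items" and isinstance(value, dict):
            cleaned[key] = strip_keywords(value)
        else:
            cleaned[key] = value
    return cleaned


# Hypothetical input schema.
stripped = strip_keywords({
    "type": "object",
    "x-order": 1,
    "properties": {"example": {"type": "integer", "ge": 0}},
    "required": ["example"],
    "additionalProperties": False,
})
```

The helper leaves `nullable` alone because dropping it would change which values the schema allows. If a removed constraint such as `ge` matters, check it in your own code.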

### Regex patterns

The `pattern` keyword supports these regex features:

* Full matching (`^...$`) and partial matching
* Quantifiers: `*`, `+`, `?`, simple `{n,m}` cases
* Character classes: `[]`, `.`, `\d`, `\w`, `\s`
* Groups: `(...)`

It doesn’t support these features:

* Backreferences to groups (for example, `\1`, `\2`)
* Lookahead and lookbehind assertions (for example, `(?=...)`, `(?!...)`)
* Word boundaries: `\b`, `\B`
* Complex `{n,m}` quantifiers with large ranges

Keep patterns simple: complex patterns might return a 400 error.
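
If a rule needs an unsupported feature, one option is to keep the basic shape in `pattern` and check the rest in your own code. This sketch assumes a hypothetical SKU format in which the number can’t be `0000`, a rule that is often written with a lookahead.

```python
import re

# Hypothetical format. This version uses an unsupported lookahead, (?!0000):
#   ^[A-Z]{3}-(?!0000)\d{4}$
# This version uses only anchors, character classes, and simple quantifiers.
SKU_PATTERN = r"^[A-Z]{3}-\d{4}$"
SKU_SCHEMA = {"type": "string", "pattern": SKU_PATTERN}


def is_valid_sku(value: str) -> bool:
    """Hypothetical helper: apply the pattern plus the rule it can't express."""
    # re.ASCII limits \d to 0-9.
    matches_shape = re.fullmatch(SKU_PATTERN, value, re.ASCII) is not None
    return matches_shape and not value.endswith("-0000")
```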

## Objects with arbitrary keys

List every key of an object, either in `properties` or as a field of the class or schema you pass to the SDK. Because `additionalProperties` must be `false`, Claude can only return the keys you list.

The API accepts an object with empty or missing `properties`, but Claude can only return `{}` for it. A map, dictionary, or record type lists no keys, and the SDKs handle it differently:

* **Python and TypeScript:** The SDK sends a `dict` or `z.record()` field as an object with empty `properties`. If you know the keys, use a nested Pydantic model or `z.object()`.
* **Java and Ruby:** The SDK raises an error.

If you don’t know the keys in advance, use an array instead. Give each item a `key` and a `value`, as in this schema:

```json
{
  "type": "array",
  "items": {
    "type": "object",
    "properties": {
      "key": { "type": "string" },
      "value": { "type": "string" }
    },
    "required": ["key", "value"],
    "additionalProperties": false
  }
}
```
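
After you parse the response, you can turn the array back into a dictionary. The `pairs_to_dict` helper and the sample data in this sketch are hypothetical. It assumes that a repeated key is an error, because this schema doesn’t prevent repeats.

```python
import json


def pairs_to_dict(pairs: list) -> dict:
    """Hypothetical helper: convert key/value items to a dictionary."""
    result = {}
    for pair in pairs:
        if pair["key"] in result:
            # Assumption: a repeated key should fail instead of overwriting.
            raise ValueError(f"duplicate key: {pair['key']}")
        result[pair["key"]] = pair["value"]
    return result


# Stand-in for response text that matches the key/value schema.
response_text = '[{"key": "color", "value": "red"}, {"key": "size", "value": "M"}]'
attributes = pairs_to_dict(json.loads(response_text))
```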

## Property ordering

Read values by key, not by position:

* **Required properties:** In JSON outputs, they keep the order of your schema’s `properties`.
* **Optional properties:** With most schemas, they can appear in any position.
* **Strict tool inputs:** Properties can appear in any order.

To avoid losing values on any model, make every property required and allow `null` for any value that your input might lack. On Claude 5.5 and earlier models, properties that allow `null` count toward the [limit on union types](https://platform.claude.com/docs/en/build-with-claude/structured-outputs/earlier-models#complexity-limits).

For related problems, see [A value is made up or missing](https://platform.claude.com/docs/en/build-with-claude/structured-outputs/troubleshooting#a-value-is-made-up-or-missing) and [An array stops after its first item](https://platform.claude.com/docs/en/build-with-claude/structured-outputs/troubleshooting#an-array-stops-after-its-first-item) in Troubleshooting structured outputs.
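
This minimal sketch shows both practices, using a hypothetical contact record: every property is required, a value that might be missing allows `null`, and the code reads values by key.

```python
import json

# Hypothetical schema: "phone" is required but can be null.
CONTACT_SCHEMA = {
    "type": "object",
    "properties": {
        "name": {"type": "string"},
        "phone": {"type": ["string", "null"]},
    },
    "required": ["name", "phone"],
    "additionalProperties": False,
}

# Stand-in for a strict tool input whose order differs from the schema's.
contact = json.loads('{"phone": null, "name": "Ada"}')

# Reading by key gives the same result in any property order.
name = contact["name"]
has_phone = contact["phone"] is not None
```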

## Schema complexity limits

The API compiles your JSON schemas, and more complex schemas take longer to compile. To prevent excessive compilation times, the API limits schema complexity.

### Explicit limits

The only explicit limit is 256 tools with `strict: true` in each request.
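
If you build the tool list dynamically, you can check this limit before you send a request. The `check_strict_tool_count` helper and the tool names in this sketch are hypothetical, and it assumes that each tool is a dictionary with an optional `strict` key.

```python
MAX_STRICT_TOOLS = 256


def check_strict_tool_count(tools: list) -> int:
    """Hypothetical helper: return the strict tool count, or raise if it's too high."""
    # Assumption: each tool is a dict. Only tools with strict set to true count.
    count = sum(1 for tool in tools if tool.get("strict") is True)
    if count > MAX_STRICT_TOOLS:
        raise ValueError(f"{count} strict tools exceeds the limit of {MAX_STRICT_TOOLS}")
    return count


# Abbreviated, hypothetical tool definitions.
strict_count = check_strict_tool_count([{"name": "a", "strict": True}, {"name": "b"}])
```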

### Additional internal limits

Additional internal limits apply to the size of the compiled schemas. Features such as optional parameters, union types, nested objects, and the number of tools interact in ways that can make the compiled result disproportionately large. A request can exceed these limits even if it meets the explicit limit.

A request that exceeds the internal limits returns a 400 error with the message `Schema is too complex for compilation.` The error means that your schemas, taken together, are too complex to compile efficiently. As a final limit, the API also enforces a **compilation timeout of 180 seconds**. Schemas that meet the explicit limit but produce very large compiled results might reach this timeout. To fix either problem, [reduce your schema’s complexity](https://platform.claude.com/docs/en/build-with-claude/structured-outputs/troubleshooting#tips-for-reducing-schema-complexity).

## Schema compilation

The API compiles a JSON output schema before Claude runs, which can add latency for a large schema. Compilation happens after any change to the schema, including a change to a `description`, and it can happen again for an unchanged schema.
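
Per-request text inside a schema therefore creates a new schema to compile. This sketch contrasts that with a fixed schema. The `summary_schema` helper and the customer names are hypothetical.

```python
import json


def summary_schema(description: str) -> dict:
    """Hypothetical helper: build a one-field schema with the given description."""
    return {
        "type": "object",
        "properties": {"summary": {"type": "string", "description": description}},
        "required": ["summary"],
        "additionalProperties": False,
    }


customers = ["Acme", "Globex", "Initech"]  # Hypothetical names.

# Putting the customer name in the description changes the schema each time.
varying = {json.dumps(summary_schema(f"Summary for {c}.")) for c in customers}

# A fixed description keeps one schema. Put the customer name in the prompt.
stable = {json.dumps(summary_schema("Summary for the customer.")) for _ in customers}
```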

A request with a JSON output schema can return one of these errors before Claude runs:

* **429 `rate_limit_error`** with the error code `schema_compilation_rate_limit_exceeded`. Your organization used up its share of compile time, for example by sending many different schemas. When this happens, even a previously compiled schema can get this error. Retry later, or send fewer distinct schemas. On Claude Models on Google Cloud (Google managed) and Amazon Bedrock, this case returns a 529 error instead.
* **529 `overloaded_error`** while the API is busy compiling schemas. Retry later.

In a batch, the API retries the request until the batch expires.
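
Outside a batch, one common way to retry later is exponential backoff with jitter. In this sketch, `ApiError`, `send`, and the retry settings are hypothetical stand-ins for your own client code, not part of an SDK. If your client already retries failed requests, check its settings before you add another layer.

```python
import random
import time


class ApiError(Exception):
    """Hypothetical error type that carries the HTTP status code."""

    def __init__(self, status: int):
        super().__init__(f"HTTP {status}")
        self.status = status


def send_with_retry(send, attempts=5, base_delay=1.0, sleep=time.sleep):
    """Call send(), retrying 429 and 529 errors. Default values are assumptions."""
    for attempt in range(attempts):
        try:
            return send()
        except ApiError as error:
            if error.status not in (429, 529) or attempt == attempts - 1:
                raise
            # Wait a random time up to a cap that doubles after each failure.
            sleep(random.uniform(0, base_delay * 2**attempt))
```

The random wait spreads out retries from parallel workers. Other errors, such as a 400 for an unsupported schema, are raised immediately because the same request would fail again.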

The following requests are more likely to get these errors, even if you use only one schema, so send them at a lower rate:

* Requests on Claude Models on Google Cloud (Google managed) or Amazon Bedrock
* Requests from an organization with [HIPAA readiness](https://platform.claude.com/docs/en/manage-claude/api-and-data-retention#hipaa-readiness) enabled
* Requests in a workspace with a [customer-managed encryption key](https://platform.claude.com/docs/en/manage-claude/cmek)
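
A simple way to slow requests down is to enforce a minimum interval between them. The `Pacer` class in this sketch is hypothetical, it assumes a single thread, and the interval is a value you would need to tune.

```python
import time


class Pacer:
    """Hypothetical helper: keep a minimum interval between requests (one thread)."""

    def __init__(self, min_interval, clock=time.monotonic, sleep=time.sleep):
        self._min_interval = min_interval
        self._clock = clock
        self._sleep = sleep
        self._next_allowed = float("-inf")  # The first call never waits.

    def wait(self):
        now = self._clock()
        if now < self._next_allowed:
            self._sleep(self._next_allowed - now)
            now = self._next_allowed
        self._next_allowed = now + self._min_interval


pacer = Pacer(min_interval=0.5)  # Assumption: 0.5 seconds is illustrative only.
```

Call `pacer.wait()` immediately before each request.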

## Next steps

<CardGroup cols={2}>
  <Card title="Troubleshooting structured outputs" icon="wrench" href="https://platform.claude.com/docs/en/build-with-claude/structured-outputs/troubleshooting">
    Fix cut-off JSON, schema errors, and unexpected values.
  </Card>

  <Card title="Structured outputs SDK helpers" icon="terminal" href="https://platform.claude.com/docs/en/build-with-claude/structured-outputs/sdk-helpers">
    Learn how the SDKs transform schemas, and review the Java, PHP, and Ruby options.
  </Card>
</CardGroup>