---
title: Structured outputs SDK helpers
url: https://platform.claude.com/docs/en/build-with-claude/structured-outputs/sdk-helpers
description: How the SDKs transform schemas for structured outputs, and the schema options in Java, PHP, and Ruby.
featureMetadata:
  status: stable
  zdr:
    eligibility: qualified
    note: "Restrictions apply to [Covered Models](https://platform.claude.com/docs/en/manage-claude/api-and-data-retention#model-specific-data-retention-requirements). Your prompts and Claude's outputs are not stored. Only the JSON schema is cached, for up to 24 hours since last use. This also covers strict tool use (`strict: true` on tools), which uses the same grammar pipeline."
  supportedModels:
    - claude-fable-5-2
    - claude-mythos-5-2
    - claude-fable-5-1
    - claude-mythos-5-1
    - claude-fable-5
    - claude-mythos-5
    - claude-mythos-preview
    - claude-opus-5-6
    - claude-opus-5-5
    - claude-opus-5
    - claude-sonnet-5-6
    - claude-sonnet-5-5
    - claude-sonnet-5
    - claude-haiku-5-5
    - claude-haiku-4-5-20251001
    - claude-opus-4-8
    - claude-opus-4-7
    - claude-opus-4-6
    - claude-sonnet-4-6
    - claude-opus-4-5-20251101
  supportedPlatforms:
    Claude API: stable
    Amazon Bedrock: stable
    Amazon Bedrock (bedrock-runtime): stable
    Claude Platform on AWS: stable
    Claude Models on Google Cloud (Anthropic managed): stable
    Claude Models on Google Cloud (Google managed): stable
    Microsoft Foundry: stable
---

## How SDK transformation works

Most SDK helpers transform schemas that use unsupported features. The transformation follows these steps:

1. **Remove unsupported constraints** (for example, `minimum`, `maximum`, `minLength`, `maxLength`).
2. **Update descriptions** by adding each unsupported constraint to the field’s description (for example, `{minimum: 100}`).
3. **Add `additionalProperties: false`** to all objects.
4. **Filter string formats** to the supported list only.
5. **Validate responses** against your original schema and all its constraints, if the helper validates responses.

Claude receives a simplified schema. For example, a field with `minimum: 100` becomes a plain integer in the sent schema, and the SDK adds `{minimum: 100}` to the field’s description. A helper that validates responses still checks the response against `minimum: 100` in your code.

The Java SDK doesn’t transform schemas. Its [local schema validation](https://platform.claude.com/docs/en/build-with-claude/structured-outputs/sdk-helpers#local-schema-validation) rejects unsupported constraints.
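
The following minimal sketch shows the idea behind steps 1, 2, 3, and 5 in plain Java, with schemas modeled as maps. It’s an illustration, not SDK code: `SchemaSimplifier`, its methods, and the way it joins descriptions are hypothetical. It handles only the four example keywords named in step 1 (other constraints, such as `multipleOf`, are also unsupported), and it recurses only into `properties`.

```java
import java.util.LinkedHashMap;
import java.util.List;
import java.util.Map;

// Hypothetical helper for illustration only; not part of any SDK.
class SchemaSimplifier {
    // The four example keywords named in step 1; not the full list of unsupported constraints.
    static final List<String> UNSUPPORTED =
        List.of("minimum", "maximum", "minLength", "maxLength");

    // Returns a simplified copy and leaves the original schema unchanged.
    @SuppressWarnings("unchecked")
    static Map<String, Object> simplify(Map<String, Object> schema) {
        Map<String, Object> out = new LinkedHashMap<>(schema);

        // Steps 1 and 2: remove each constraint and record it in the description.
        for (String keyword : UNSUPPORTED) {
            Object value = out.remove(keyword);
            if (value != null) {
                String note = "{" + keyword + ": " + value + "}";
                out.merge("description", note, (old, added) -> old + " " + added);
            }
        }

        // Step 3: close each object, then simplify its properties recursively.
        if ("object".equals(out.get("type"))) {
            out.put("additionalProperties", false);
            Object properties = out.get("properties");
            if (properties instanceof Map) {
                Map<String, Object> simplified = new LinkedHashMap<>();
                ((Map<String, Object>) properties).forEach((name, child) ->
                    simplified.put(name, simplify((Map<String, Object>) child)));
                out.put("properties", simplified);
            }
        }
        return out;
    }

    // Step 5 (minimum only): check a response value against the original schema.
    static boolean meetsMinimum(Map<String, Object> original, double value) {
        Object minimum = original.get("minimum");
        return minimum == null || value >= ((Number) minimum).doubleValue();
    }

    public static void main(String[] args) {
        Map<String, Object> quantity = Map.of("type", "integer", "minimum", 100);
        System.out.println(simplify(quantity));          // {type=integer, description={minimum: 100}}
        System.out.println(meetsMinimum(quantity, 42));  // false
    }
}
```

The sketch copies the schema instead of modifying it, because step 5 needs the original constraints after the response arrives.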

## Java

Declare your schema classes as top-level classes or `static` nested classes. The SDK uses the Jackson Databind library (`com.fasterxml.jackson.databind`) to deserialize JSON responses into your class instances, and Jackson can’t instantiate non-static inner classes.
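
A short reflection sketch shows the difference. The compiler gives a non-static inner class’s constructor an implicit parameter for the enclosing instance, so the class has no true no-argument constructor. The class and method names here are hypothetical, and the sketch uses only the standard library, not Jackson.

```java
// Hypothetical names for illustration; uses reflection only, not Jackson.
class SchemaClasses {
    static class Nested {
        public String title;
    }

    class Inner {
        public String title;
    }

    // Returns true if the class declares a constructor with no parameters.
    static boolean hasNoArgConstructor(Class<?> type) {
        try {
            type.getDeclaredConstructor();
            return true;
        } catch (NoSuchMethodException e) {
            return false;
        }
    }

    public static void main(String[] args) {
        System.out.println(hasNoArgConstructor(Nested.class));  // true
        // Inner's implicit constructor takes the enclosing SchemaClasses instance.
        System.out.println(hasNoArgConstructor(Inner.class));   // false
    }
}
```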

### Generic type erasure

Java keeps generic type information for fields in the class’s metadata, but type erasure removes it in other scopes, such as local variables. The SDK can derive a valid JSON schema from a `BookList.books` field of type `List<Book>`, but not from a local variable of the same type, because the element type `Book` isn’t available at runtime.
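
This minimal sketch uses standard reflection to show what survives erasure. The `ErasureDemo` class and its methods are hypothetical, and `Book` is reduced to one field.

```java
import java.lang.reflect.ParameterizedType;
import java.lang.reflect.Type;
import java.util.ArrayList;
import java.util.List;

// Hypothetical names for illustration; not SDK code.
class ErasureDemo {
    static class Book {
        public String title;
    }

    static class BookList {
        public List<Book> books;
    }

    // The field's generic signature is stored in the class file, so Book is recoverable.
    static Type fieldElementType() {
        try {
            Type type = BookList.class.getField("books").getGenericType();
            return ((ParameterizedType) type).getActualTypeArguments()[0];
        } catch (NoSuchFieldException e) {
            throw new IllegalStateException(e);
        }
    }

    // The runtime class of a local List<Book> exposes only the type variable name.
    static String localElementType() {
        List<Book> books = new ArrayList<>();
        return books.getClass().getTypeParameters()[0].getName();
    }

    public static void main(String[] args) {
        System.out.println(fieldElementType() == Book.class);  // true
        System.out.println(localElementType());                // E
    }
}
```

This is why a wrapper class such as `BookList` is useful when the output you want is a list.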

### Conversion errors

If converting a JSON response to a Java class instance fails, the error message includes the JSON response to help with diagnosis. If the response might contain sensitive information, don’t log the error message directly, or redact the sensitive details first.
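
One possible redaction approach is to drop everything from the first `{` or `[` onward before logging. The `ErrorRedaction` helper, the exception type, and the sample message are hypothetical.

```java
// Hypothetical helper for illustration; not part of the SDK.
class ErrorRedaction {
    // Drops everything from the first '{' or '[' onward.
    static String safeSummary(RuntimeException error) {
        String message = String.valueOf(error.getMessage());
        String redacted = message.replaceFirst("(?s)[\\[{].*", "[redacted]");
        return error.getClass().getSimpleName() + ": " + redacted;
    }

    public static void main(String[] args) {
        // Hypothetical message; the SDK's wording and exception type may differ.
        RuntimeException error =
            new IllegalStateException("Could not convert: {\"email\": \"jo@example.com\"}");
        System.err.println(safeSummary(error));
        // IllegalStateException: Could not convert: [redacted]
    }
}
```

Log the returned string rather than the exception object, because a logger that prints the exception also prints its original message and causes.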

### Local schema validation

Structured outputs support a [subset of the JSON Schema language](https://platform.claude.com/docs/en/build-with-claude/structured-outputs/schema-rules#json-schema-limitations). The SDK generates schemas from your classes to fit this subset, and the `outputConfig(Class<T>)` method validates the schema derived from the specified class.

* **Local validation:** The SDK validates the schema without sending a request.
* **Remote validation:** The API also validates the JSON schema when it receives the request.
* **Version compatibility:** If the SDK version is outdated, local validation might reject a schema that remote validation accepts.
* **Disabling local validation:** Pass `JsonSchemaLocalValidation.NO` if you encounter compatibility issues:

```java
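import com.anthropic.core.JsonSchemaLocalValidation;
import com.anthropic.models.messages.MessageCreateParams;
import com.anthropic.models.messages.Model;
import com.anthropic.models.messages.StructuredMessageCreateParams;
import java.util.List;

static class BookList {
    public List<String> books;
}

void main() {
    StructuredMessageCreateParams<BookList> createParams = MessageCreateParams.builder()
        .model(Model.CLAUDE_OPUS_5_6)
        .maxTokens(2048)
        // Skip the local check; the API still validates the schema remotely.
        .outputConfig(BookList.class, JsonSchemaLocalValidation.NO)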
        .addUserMessage("List some famous late twentieth century novels.")
        .build();
}
```

### Streaming

Structured outputs also work with streaming. Because the response arrives in pieces across stream events, accumulate the full response before deserializing the JSON.

Use `MessageAccumulator` to collect the JSON strings from the stream. When the stream ends, call `MessageAccumulator.message(Class<T>)` to convert the accumulated `Message` into a `StructuredMessage`, which deserializes the JSON into your Java class.
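
The following sketch shows why accumulation comes first: a chunk boundary can fall in the middle of a JSON string, so an individual chunk may not parse on its own. `JsonChunkBuffer` is a hypothetical stand-in, not the SDK’s `MessageAccumulator`, and the chunk boundaries are made up.

```java
import java.util.List;

// Hypothetical stand-in for illustration; use MessageAccumulator with the SDK.
class JsonChunkBuffer {
    private final StringBuilder text = new StringBuilder();
    private boolean finished;

    void append(String chunk) {
        text.append(chunk);
    }

    void finish() {
        finished = true;
    }

    // Refuses to return partial JSON that a deserializer would reject.
    String json() {
        if (!finished) {
            throw new IllegalStateException("The stream hasn't finished");
        }
        return text.toString();
    }

    public static void main(String[] args) {
        // Made-up chunks; none of them is valid JSON on its own.
        List<String> chunks = List.of("{\"books\": [\"Bel", "oved\", \"White", " Noise\"]}");
        JsonChunkBuffer buffer = new JsonChunkBuffer();
        chunks.forEach(buffer::append);
        buffer.finish();
        System.out.println(buffer.json());  // {"books": ["Beloved", "White Noise"]}
    }
}
```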

### JSON schema properties

When the SDK derives a JSON schema from your Java classes, by default it includes a property for each `public` field or `public` getter method and excludes non-`public` fields and getter methods.

To change what’s included, use [Jackson annotations](https://platform.claude.com/docs/en/build-with-claude/structured-outputs/sdk-helpers#annotations-jackson-and-swagger).

If you define `private` fields with `public` getter methods, the SDK derives the property name from the getter (for example, `private` field `myValue` with `public` method `getMyValue()` produces a `"myValue"` property). To use a non-conventional getter name, annotate the method with `@JsonProperty`.

Each class must define at least one property for the JSON schema. A validation error occurs if no fields or getter methods can produce schema properties, such as when:

* The class has no fields or getter methods
* All `public` members are annotated with `@JsonIgnore`, and no non-`public` member is annotated with `@JsonProperty`
* The class has only non-`public` members, and none is annotated with `@JsonProperty`
* A field uses a `Map` type, which produces an empty `"properties"` field (to avoid this, see [Objects with arbitrary keys](https://platform.claude.com/docs/en/build-with-claude/structured-outputs/schema-rules#objects-with-arbitrary-keys))
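
The default rules can be approximated with reflection, as in this sketch. `PropertyNames` is hypothetical and simplifies what the SDK does: it ignores annotations and `Map` fields, and it assumes getters follow the `getX()` pattern.

```java
import java.lang.reflect.Field;
import java.lang.reflect.Method;
import java.lang.reflect.Modifier;
import java.util.Set;
import java.util.TreeSet;

// Hypothetical approximation for illustration; not the SDK's schema generator.
class PropertyNames {
    static class Sample {
        public String title;     // included: public field
        private int myValue;     // included through its public getter
        private String secret;   // excluded: private, no getter

        public int getMyValue() {
            return myValue;
        }
    }

    static class Hidden {
        private String secret;   // no public members, so no properties
    }

    static Set<String> of(Class<?> type) {
        Set<String> names = new TreeSet<>();
        for (Field field : type.getFields()) {
            if (!Modifier.isStatic(field.getModifiers())) {
                names.add(field.getName());
            }
        }
        for (Method method : type.getMethods()) {
            String name = method.getName();
            // Assumption: getters are named getX(), take no arguments, and return a value.
            boolean isGetter = name.startsWith("get") && name.length() > 3
                && method.getParameterCount() == 0
                && method.getReturnType() != void.class
                && !Modifier.isStatic(method.getModifiers())
                && method.getDeclaringClass() != Object.class;  // skips getClass()
            if (isGetter) {
                names.add(Character.toLowerCase(name.charAt(3)) + name.substring(4));
            }
        }
        if (names.isEmpty()) {
            throw new IllegalArgumentException(type.getSimpleName() + " has no properties");
        }
        return names;
    }

    public static void main(String[] args) {
        System.out.println(of(Sample.class));  // [myValue, title]
    }
}
```

Calling `of(Hidden.class)` throws, which mirrors the validation error for a class with no usable properties.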

### Composition and inheritance

Your Java classes can use composition and inheritance to share structure when defining JSON schemas. Each pattern affects the output structure differently.

**Composition** produces nested JSON output. For example, the class `Composed` composes `A` and `B`:

```java
static class A {
    public String a;
}

static class B {
    public String b;
}

static class Composed {
    public A composedA;
    public B composedB;
}
```

The JSON output has this nested structure:

```json Output
{
  "composedA": { "a": "hello" },
  "composedB": { "b": "world" }
}
```

**Inheritance** produces flat JSON output. For example, the class `Derived` extends `Base`:

```java
static class Base {
    public String a;
}

static class Derived extends Base {
    public String b;
}
```

The JSON output has this flat structure:

```json Output
{
  "a": "hello",
  "b": "world"
}
```
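
A minimal sketch of why the two shapes differ, reusing the same classes: inherited `public` fields belong to the subclass itself, while a composed field points to another class and becomes a nested object. `OutputShape` is hypothetical and assumes every field is either a `String` or another schema class.

```java
import java.lang.reflect.Field;
import java.util.Map;
import java.util.TreeMap;

// Hypothetical helper for illustration; not the SDK's schema generator.
class OutputShape {
    static class A { public String a; }
    static class B { public String b; }
    static class Composed { public A composedA; public B composedB; }

    static class Base { public String a; }
    static class Derived extends Base { public String b; }

    // Assumption: each field is a String or another (non-recursive) schema class.
    static Map<String, Object> of(Class<?> type) {
        Map<String, Object> shape = new TreeMap<>();
        // getFields() returns public fields, including those inherited from superclasses.
        for (Field field : type.getFields()) {
            Class<?> fieldType = field.getType();
            shape.put(field.getName(), fieldType == String.class ? "string" : of(fieldType));
        }
        return shape;
    }

    public static void main(String[] args) {
        System.out.println(of(Composed.class));  // {composedA={a=string}, composedB={b=string}}
        System.out.println(of(Derived.class));   // {a=string, b=string}
    }
}
```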

### Annotations (Jackson and Swagger)

You can use Jackson Databind annotations to enrich the JSON schema derived from your Java classes:

```java
import com.fasterxml.jackson.annotation.JsonClassDescription;
import com.fasterxml.jackson.annotation.JsonIgnore;
import com.fasterxml.jackson.annotation.JsonPropertyDescription;
import java.util.List;

static class Person {

    @JsonPropertyDescription("The first name and surname of the person")
    public String name;

    public int birthYear;

    @JsonPropertyDescription("The year the person died, or 'present' if the person is living.")
    public String deathYear;
}

@JsonClassDescription("The details of one published book")
static class Book {

    public String title;
    public Person author;

    @JsonPropertyDescription("The year in which the book was first published.")
    public int publicationYear;

    @JsonIgnore
    public String genre;
}

static class BookList {
    public List<Book> books;
}
```

Annotation summary:

* `@JsonClassDescription`: Add a description to a class
* `@JsonPropertyDescription`: Add a description to a field or getter method
* `@JsonIgnore`: Exclude a `public` field or getter from the schema
* `@JsonProperty`: Include a non-`public` field or getter in the schema

If you use `@JsonProperty(required = false)`, the SDK ignores the `false` value. Class-derived schemas always mark all properties as required.

You can also use Swagger Core (OpenAPI 3) `@Schema` and `@ArraySchema` annotations for type-specific constraints:

```java
import io.swagger.v3.oas.annotations.media.ArraySchema;
import io.swagger.v3.oas.annotations.media.Schema;
import java.util.List;

static class Article {

    @ArraySchema(minItems = 1)
    public List<String> authors;

    public String title;

    @Schema(format = "date")
    public String publicationDate;

    public int pageCount;
}
```

Local validation checks that you haven’t used any unsupported constraint keywords, but constraint values aren’t validated locally. For example, an unsupported `"format"` value might pass local validation but cause a remote error.
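
This sketch shows the gap between checking keywords and checking values. `KeywordCheck` is hypothetical, the keyword list is assumed to be only the four examples from the transformation steps, and `"made-up-format"` is a placeholder for an unsupported value.

```java
import java.util.Collections;
import java.util.Map;
import java.util.Set;

// Hypothetical illustration; not the SDK's local validator.
class KeywordCheck {
    // Assumption: a partial list of unsupported keywords.
    static final Set<String> UNSUPPORTED =
        Set.of("minimum", "maximum", "minLength", "maxLength");

    // Inspects keyword names only and never looks at their values.
    static boolean passesLocally(Map<String, Object> fieldSchema) {
        return Collections.disjoint(fieldSchema.keySet(), UNSUPPORTED);
    }

    public static void main(String[] args) {
        // Rejected: the keyword itself is unsupported.
        System.out.println(passesLocally(Map.of("type", "integer", "minimum", 1)));  // false
        // Accepted: "format" is allowed, and its placeholder value goes unchecked.
        System.out.println(passesLocally(Map.of("type", "string", "format", "made-up-format")));  // true
    }
}
```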

If you use both Jackson and Swagger annotations to set the same schema field, the Jackson annotation takes precedence.

## PHP

### Type inference

The SDK maps native PHP 8 property types to JSON Schema:

| PHP type | JSON Schema |
| ----- | ----- |
| `string` | `"string"` |
| `int` | `"integer"` |
| `float` | `"number"` |
| `bool` | `"boolean"` |
| `array` | `"array"` (see the paragraph after this table) |
| `?type` (nullable) | Optional field |
| Class implementing `StructuredOutputModel` | Nested object |

For `array` properties, the SDK adds an `items` schema only when the element type is a nested `StructuredOutputModel`, declared with `#[Constrained(itemClass: MyModel::class)]` or a `/** @var MyModel[] */` docblock. Arrays of scalars (`string[]`, `int[]`) emit an unconstrained `{"type":"array"}`.

All non-nullable properties become required fields.

### Constraints

Add constraints with the `#[Constrained]` attribute:

```php
use Anthropic\Lib\Attributes\Constrained;
use Anthropic\Lib\Concerns\StructuredOutputModelTrait;
use Anthropic\Lib\Contracts\StructuredOutputModel;

class Address implements StructuredOutputModel
{
    use StructuredOutputModelTrait;

    public string $street;
}

class Profile implements StructuredOutputModel
{
    use StructuredOutputModelTrait;

    #[Constrained(description: 'Age in years', minimum: 0, maximum: 150)]
    public int $age;

    #[Constrained(format: 'email')]
    public string $email;

    #[Constrained(itemClass: Address::class, minItems: 1)]
    public array $addresses;
}
```

**API-enforced constraints** (sent in the schema): `description`, `format`, `const`, `itemClass`, `minItems` (0 or 1 only).

**SDK-validated constraints** (removed from the sent schema, appended to the description, and validated against the response): `minimum`, `maximum`, `multipleOf`, `minLength`, `maxLength`.

## Ruby

The Ruby SDK provides these features for defining richer schemas in your models:

* **`doc:` keyword:** Adds a description to a field in the generated schema.
* **`Anthropic::ArrayOf[T]`:** Defines a typed array. Pass array-level constraints (`min_items:`, `max_items:`) as keywords on `required`/`optional`, not on `ArrayOf` itself.
* **`Anthropic::EnumOf[:a, :b]`:** Defines an enum field limited to the listed values.
* **`Anthropic::UnionOf[T1, T2]`:** Defines a union type, mapped to `anyOf`.

```ruby
require "anthropic"

class FamousNumber < Anthropic::BaseModel
  required :value, Float
  optional :reason, String, doc: "why is this number mathematically significant?"
end

class Output < Anthropic::BaseModel
  # Array constraints go on `required`, not on `ArrayOf`.
  required :numbers, Anthropic::ArrayOf[FamousNumber], min_items: 3, max_items: 5
end

client = Anthropic::Client.new

message = client.messages.create(
  model: Anthropic::Model::CLAUDE_OPUS_5_6,
  max_tokens: 1024,
  messages: [{ role: "user", content: "give me some famous numbers" }],
  output_config: { format: Output }
)

message.parsed_output
# => #<Output numbers=[#<FamousNumber value=3.14159... reason="Pi is...">...]>
```

## Next steps

<CardGroup cols={2}>
  <Card title="Structured outputs schema rules" icon="check" href="https://platform.claude.com/docs/en/build-with-claude/structured-outputs/schema-rules">
    Supported JSON Schema features, property order, complexity limits, and schema compilation.
  </Card>

  <Card title="Using a raw JSON schema for structured outputs" icon="code-brackets" href="https://platform.claude.com/docs/en/build-with-claude/structured-outputs/raw-json-schema">
    Send a schema from a file, an OpenAPI spec, or code.
  </Card>
</CardGroup>